---
title: Additional resources
url: https://platform.claude.com/docs/en/about-claude/additional-resources
description: Resources for learning to build with Claude, plus documentation formats optimized for AI ingestion.
---

## Learning resources

<CardGroup cols={3}>
  <Card title="Quickstarts" icon="lightning" href="https://github.com/anthropics/claude-quickstarts">
    Deployable applications built with the Claude API.
  </Card>

  <Card title="Courses" icon="graduation-cap" href="https://academy.claude.com/courses">
    Step-by-step lessons on building with Claude.
  </Card>

  <Card title="Claude Cookbook" icon="fork-knife" href="https://platform.claude.com/cookbook">
    Code samples and implementations you can reproduce.
  </Card>

  <Card title="Use case guides" icon="compass" href="https://platform.claude.com/docs/en/about-claude/use-case-guides/overview">
    In-depth guides to implementing common use cases with Claude in production.
  </Card>

  <Card title="Glossary" icon="book-bookmark" href="https://platform.claude.com/docs/en/about-claude/glossary">
    Key terms and concepts for working with Claude and language models.
  </Card>
</CardGroup>

## Resources for AI ingestion

<CardGroup cols={2}>
  <Card title="API primer for Claude ingestion" icon="settings" href="https://platform.claude.com/docs/en/claude_api_primer">
    Concise API guide written for Claude to ingest.
  </Card>

  <Card title="llms.txt" icon="file" href="https://platform.claude.com/llms.txt">
    LLM-optimized documentation index.
  </Card>
</CardGroup>
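
One way to use the `llms.txt` index is to filter it down to the pages relevant to a task before passing anything to a model. The following is a minimal sketch, assuming the index lists pages as Markdown bullet links of the form `- [Title](url)`; check the live file before relying on that layout. The names `fetch_index`, `find_pages`, and `SAMPLE_INDEX`, along with the `example.com` entries, are hypothetical and exist only for illustration.

```python
import re
import urllib.request

# URL taken from the llms.txt card on this page.
LLMS_TXT_URL = "https://platform.claude.com/llms.txt"

# Assumption: each entry is a Markdown bullet such as "- [Title](url)".
# Group 1 captures the title and group 2 captures the URL.
LINK_PATTERN = re.compile(r"^[ \t]*[-*][ \t]*\[([^\]]+)\]\(([^)\s]+)\)", re.MULTILINE)


def fetch_index(url: str = LLMS_TXT_URL) -> str:
    """Hypothetical helper: download the index and decode it as UTF-8 (assumed encoding)."""
    with urllib.request.urlopen(url, timeout=30) as response:
        return response.read().decode("utf-8")


def find_pages(index_text: str, keyword: str) -> list:
    """Hypothetical helper: return (title, url) pairs whose title or URL contains keyword."""
    needle = keyword.lower()  # Match case-insensitively.
    return [
        (title, url)
        for title, url in LINK_PATTERN.findall(index_text)
        if needle in title.lower() or needle in url.lower()
    ]


# Hypothetical stand-in for the real file, so the example runs offline.
SAMPLE_INDEX = """# Example docs

## Pages
- [Glossary](https://example.com/glossary.md): Key terms
- [Use case guides](https://example.com/use-cases.md)
"""

print(find_pages(SAMPLE_INDEX, "glossary"))
# prints [('Glossary', 'https://example.com/glossary.md')]
```

To search the live index instead, call `find_pages(fetch_index(), "glossary")`. Keeping the download separate from the filtering lets you fetch the index once and reuse it for several searches.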