---
title: API credits for Max, Ultra, and Team plans
url: https://platform.claude.com/docs/en/about-claude/api-credits-for-subscribers
description: Claim the monthly Claude Platform credits included with Claude Max, Ultra, and Team plans, and learn what they cover.
---

Claude Max, Ultra, and Team plans include monthly credits for the Claude API. To claim them, you link a [Claude Console](https://platform.claude.com/) organization to your plan. Credits then arrive in that organization each billing cycle (or monthly for annual plans), and you can use them to build and run your own applications and agents. You don’t need to add a payment method to Claude Platform.

<Note>
  These credits apply only to the Claude API. They aren’t available on any [cloud platform](https://platform.claude.com/docs/en/api/overview#cloud-platform-apis), even if you use the Claude Console with that platform.
</Note>

## Summary

| Topic | Details |
| ----- | ----- |
| **Eligible plans** | Max, Ultra, and Team, including discounted Team plans |
| **Monthly amount** | $100 USD (Max), $200 USD (Ultra), up to $500 USD (Team, pooled\*) |
| **Covers** | Claude API, Claude Managed Agents, Claude Agent SDK, and Playground |
| **Doesn’t cover** | Claude Code, extra usage in the Claude apps, or any cloud platform |
| **Refresh** | Each billing cycle (or monthly for annual plans) |
| **Expiry** | End of each billing cycle (or monthly for annual plans), with no rollover |
| **Payment method for Claude Platform** | Not required |

## API credit amounts

| Plan | Monthly credit |
| ----- | ----- |
| Max | $100 USD |
| Ultra | $200 USD |
| Team, Standard seat | $20 USD per seat\* |
| Team, Premium seat | $100 USD per seat\* |
| Discounted Team plans (Nonprofit, Scientists) | Same as Team: $20 USD per Standard seat, $100 USD per Premium seat\* |

\*On Team plans, credits for all seats are pooled into one monthly balance, capped at $500 USD. Each monthly credit, including the first, is based on the seats on your plan at the start of that billing month. For example, a team with three Standard seats and two Premium seats receives $260 USD a month. Adding another Premium seat raises the next month’s credit to $360 USD.
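
The pooling rule reduces to a capped sum. The following minimal sketch uses the per-seat amounts and cap listed on this page; the function and constant names are hypothetical and aren’t part of any Anthropic SDK.

```python
# Amounts in USD, taken from the Team plan credit rules.
STANDARD_SEAT_USD = 20
PREMIUM_SEAT_USD = 100
TEAM_POOL_CAP_USD = 500


def team_monthly_credit(standard_seats: int, premium_seats: int) -> int:
    """Hypothetical helper: pooled credit for seats held at the start of the billing month."""
    uncapped = standard_seats * STANDARD_SEAT_USD + premium_seats * PREMIUM_SEAT_USD
    # The pool never exceeds the cap, however many seats the plan has.
    return min(uncapped, TEAM_POOL_CAP_USD)


print(team_monthly_credit(3, 2))   # 260
print(team_monthly_credit(3, 3))   # 360
print(team_monthly_credit(10, 4))  # 500 (600 before the cap)
```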

## Eligibility

* Your eligible plan must be active and in good standing.
* New subscribers can claim credits after 7 days on an eligible plan.
* Plans purchased through Claude for iOS or Claude for Android are eligible. Claim your credits on [claude.ai](https://claude.ai) in a web browser.
* Free, Pro, and Enterprise plans aren’t eligible.
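
All of these conditions must hold at once. This sketch expresses them as a single check. The function name and parameters are hypothetical.

```python
ELIGIBLE_PLANS = {"max", "ultra", "team"}
WAIT_DAYS = 7


def can_claim(plan: str, active_in_good_standing: bool, days_on_plan: int) -> bool:
    """Hypothetical helper: True if the plan type, standing, and wait period all qualify."""
    return (
        plan.lower() in ELIGIBLE_PLANS
        and active_in_good_standing
        and days_on_plan >= WAIT_DAYS
    )


print(can_claim("Max", True, 7))  # True
print(can_claim("Max", True, 4))  # False
print(can_claim("Pro", True, 31))  # False
```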

## Claim your credits

### Before you start

You need a qualifying role on both your Claude plan and your Claude Console organization:

| Where | Required role |
| ----- | ----- |
| **Claude plan** | Max or Ultra: the subscriber<br />Team: Primary Owner or Owner |
| **Claude Console organization** | Admin or Billing |

If you don’t have a Claude Console organization, create one at [platform.claude.com](https://platform.claude.com/) before you start or during the claim flow.

### Steps

<Steps>
  <Step title="Open billing settings">
    On claude.ai, go to **Settings > Billing** on a Max or Ultra plan, or **Organization settings > Billing** on a Team plan.
  </Step>

  <Step title="Link a Console organization">
    In the **API credits** section, select the Console organization that should receive the credits, then link it. By linking, you accept the [program terms](https://www.anthropic.com/legal/credit-terms).
  </Step>

  <Step title="Start building">
    Your credits appear in the **Promotional credits** section of the [Billing](https://platform.claude.com/spending/billing) page in the Console. Make your first request from the linked organization. See [Get started with Claude](https://platform.claude.com/docs/en/get-started).
  </Step>
</Steps>
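
A first request might look like the following sketch, which calls the Messages endpoint with only the Python standard library. It assumes `ANTHROPIC_API_KEY` holds a key created in the linked organization, and that `CLAUDE_MODEL` (a hypothetical variable name) holds the ID of a model you can access. The `build_request` helper is also hypothetical.

```python
import json
import os
import urllib.request

API_URL = "https://api.anthropic.com/v1/messages"


def build_request(api_key: str, model: str, prompt: str) -> urllib.request.Request:
    """Hypothetical helper: build a single-turn Messages API request."""
    body = {
        "model": model,
        "max_tokens": 256,
        "messages": [{"role": "user", "content": prompt}],
    }
    return urllib.request.Request(
        API_URL,
        data=json.dumps(body).encode("utf-8"),
        headers={
            "x-api-key": api_key,
            "anthropic-version": "2026-10-21",
            "content-type": "application/json",
        },
        method="POST",
    )


# Assumption: the key belongs to the linked organization; CLAUDE_MODEL is a hypothetical name.
api_key = os.environ.get("ANTHROPIC_API_KEY")
model = os.environ.get("CLAUDE_MODEL")

# Send the request only when both values are set.
if api_key and model:
    with urllib.request.urlopen(build_request(api_key, model, "Hello, Claude")) as response:
        reply = json.load(response)
    # Print only the text blocks in the response content.
    print("".join(block["text"] for block in reply["content"] if block["type"] == "text"))
```

The credits belong to the linked organization, so a key from a different organization doesn’t draw from them.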

<Warning>
  Each plan links to one Console organization, and each Console organization can receive credits from one plan. You can’t change the linked organization yourself, so link the organization you plan to build in. To change it later, [contact support](https://support.claude.com/en/articles/9015913-how-to-get-support).
</Warning>

Subscribers who aren’t eligible don’t see API credits on their settings page. If you think you’re eligible but don’t see them, [contact support](https://support.claude.com/en/articles/9015913-how-to-get-support).

## What the credits cover

You can use these credits only on Claude Platform. The following table shows which products they cover:

| Product | Covered |
| ----- | ----- |
| [Claude API](https://platform.claude.com/docs/en/api/overview) | Yes |
| [Claude Managed Agents](https://platform.claude.com/docs/en/managed-agents/overview) | Yes |
| [Claude Agent SDK](https://code.claude.com/docs/en/agent-sdk/overview) | Yes |
| [Playground](https://platform.claude.com/playground) in the Claude Console | Yes |
| Claude Code | No |
| Extra usage in the Claude apps | No |
| Any [cloud platform](https://platform.claude.com/docs/en/api/overview#cloud-platform-apis) | No |

## How credits are applied

* **Timing.** Credits arrive each billing cycle, shortly after your plan payment is processed. On annual plans, credits arrive monthly.
* **Order.** Included credits are spent first, then any credits you’ve purchased. Auto-reload is based only on your purchased balance. It reloads when that balance reaches your threshold, even if included credits remain.
* **Expiry.** Unused credits expire at the end of each billing cycle (or monthly for annual plans) and don’t roll over.
* **Sharing.** All usage of the [covered products](https://platform.claude.com/docs/en/about-claude/api-credits-for-subscribers#what-the-credits-cover) in the linked organization draws from the same balance. To cap spending on a project, give it its own workspace and set that workspace’s [spend limit](https://platform.claude.com/docs/en/manage-claude/workspaces#setting-workspace-limits).
* **Visibility.** Your credits, with their amount and expiry date, appear in the **Promotional credits** section of the [Billing](https://platform.claude.com/spending/billing) page in the Console.
* **Your Claude plan.** Credits don’t change your usage limits in Claude or Claude Code.
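
The order, auto-reload, and expiry rules can be modeled with two separate balances. This is an illustrative sketch rather than the billing system’s actual logic: all names are hypothetical, amounts are in cents, and it assumes that reaching the threshold means being at or below it.

```python
from dataclasses import dataclass


@dataclass
class Balance:
    """Hypothetical model of an organization's balances, in cents."""
    included: int   # monthly plan credits
    purchased: int  # credits you bought


def charge(balance: Balance, cost: int) -> int:
    """Spend included credits first, then purchased credits. Return any uncovered amount."""
    from_included = min(cost, balance.included)
    from_purchased = min(cost - from_included, balance.purchased)
    balance.included -= from_included
    balance.purchased -= from_purchased
    return cost - from_included - from_purchased


def should_auto_reload(balance: Balance, threshold: int) -> bool:
    """Check only the purchased balance. Assumption: triggers at or below the threshold."""
    return balance.purchased <= threshold


def start_new_cycle(balance: Balance, grant: int) -> None:
    """Replace the included balance, because unused credits don't roll over."""
    balance.included = grant


balance = Balance(included=100_00, purchased=10_00)
print(should_auto_reload(balance, threshold=15_00))  # True, even with included credits left
charge(balance, 105_00)
print(balance)  # Balance(included=0, purchased=500)
```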

## Spend limits and rate limits

Credits don’t change how [rate limits and spend limits](https://platform.claude.com/docs/en/api/rate-limits) work:

* Usage paid with credits counts toward your organization’s [monthly spend cap](https://platform.claude.com/docs/en/api/rate-limits#spend-limits). Spend caps reset on the first of each calendar month, whereas credits refresh on your billing cycle (or monthly for annual plans).
* Organizations linked to an eligible plan move up to at least the Start tier. If their monthly credits are over $200 USD, they move up to at least the Build tier.
* Claiming credits doesn’t otherwise change your [usage tier](https://platform.claude.com/docs/en/api/rate-limits#about-rate-limits), and these credits don’t count toward moving to a higher tier.
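
Two details in these rules are easy to miss: the tier threshold is strictly over $200 USD, and the spend cap and the credits run on different schedules. The following sketch illustrates both. The function names are hypothetical, and it assumes a monthly billing day between 1 and 28.

```python
from datetime import date


def minimum_tier(monthly_credit_usd: int) -> str:
    """Hypothetical helper: the lowest tier a linked organization moves up to."""
    return "Build" if monthly_credit_usd > 200 else "Start"


def next_spend_cap_reset(today: date) -> date:
    """Spend caps reset on the first of the next calendar month."""
    year, month_index = divmod(today.year * 12 + today.month, 12)
    return date(year, month_index + 1, 1)


def next_credit_refresh(today: date, billing_day: int) -> date:
    """Credits follow the billing cycle. Assumption: billing_day is between 1 and 28."""
    if today.day < billing_day:
        return today.replace(day=billing_day)
    return next_spend_cap_reset(today).replace(day=billing_day)


print(minimum_tier(200))  # Start
print(minimum_tier(260))  # Build

today = date(2025, 3, 10)
print(next_credit_refresh(today, billing_day=20))  # 2025-03-20
print(next_spend_cap_reset(today))                 # 2025-04-01
```

Because the two dates usually differ, usage from two credit cycles can count toward the same monthly spend cap.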

### When credits run out

* **If the organization has other credits**, requests continue using purchased credits. Auto-reload, if it’s turned on, adds credits to the purchased balance.
* **If the organization has no credits left**, API requests stop until your next monthly API credits arrive. Usage is never charged to your Claude plan. To keep building, purchase credits or turn on auto-reload on the [Billing](https://platform.claude.com/spending/billing) page in the Console.
* **If your organization is invoiced through Anthropic sales**, usage beyond the API credits is billed as usual.

When the balance is exhausted, API requests return this error message:

```text wrap
Your credit balance is too low to access the Anthropic API. Please go to Plans & Billing to upgrade or purchase credits.
```

If an organization holds only these credits, usage they don’t cover fails. For example, a Claude Code session displays:

```text wrap
Credit balance too low · Add funds: https://platform.claude.com/spending/billing
```
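
Your application can treat the API’s low-balance error differently from temporary failures. This sketch assumes the message arrives in the `error.message` field of a JSON error body and matches on its wording, which could change. The helper name and the sample body are hypothetical.

```python
import json

# Fragment of the low-balance message. Assumption: this wording stays stable.
LOW_BALANCE_TEXT = "credit balance is too low"


def is_low_balance_error(body: str) -> bool:
    """Hypothetical helper: True if an error response body reports an exhausted balance."""
    try:
        payload = json.loads(body)
    except json.JSONDecodeError:
        return False  # Not JSON, so not a recognizable API error body.
    error = payload.get("error") if isinstance(payload, dict) else None
    message = error.get("message", "") if isinstance(error, dict) else ""
    return LOW_BALANCE_TEXT in str(message).lower()


# Hypothetical sample body with only the field this check reads.
sample = json.dumps(
    {"error": {"message": "Your credit balance is too low to access the Anthropic API."}}
)
print(is_low_balance_error(sample))  # True
```

Retrying doesn’t help until the organization has credits again, so alerting someone with billing access is usually more useful than a retry loop.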

## If your plan changes

| Change | What happens |
| ----- | ----- |
| Cancel, downgrade to an ineligible plan, or refund | New credits stop when your plan ends. Credits you already have stay usable until they expire. |
| Upgrade from Max to Ultra | You receive prorated API credits right away, then $200 USD each billing cycle. If you subscribe through Google Play, the $200 USD credit arrives later, by your next renewal at the latest. |
| Upgrade from Max or Ultra to Team | The link to your Max or Ultra plan ends. A Team owner can claim the team’s credits after the Team plan has been active for 7 days. |
| Add or remove Team seats | Seats you add count starting with the next billing month’s credit. Seats you remove stay on your plan until it renews, so the credit might be lower after the renewal. The pool stays capped at $500 USD. |

## Use your credits efficiently

Your monthly cost depends mainly on the model you choose and how often your application runs. To use fewer credits:

* Choose a model that fits each task. To learn how, see [Choosing the right model](https://platform.claude.com/docs/en/about-claude/models/choosing-a-model).
* Use [prompt caching](https://platform.claude.com/docs/en/build-with-claude/prompt-caching) for repeated context.
* Use the [Message Batches API](https://platform.claude.com/docs/en/build-with-claude/batch-processing) for work that doesn’t need an immediate response. Batch requests cost 50 percent less than standard requests.
* Check [pricing](https://platform.claude.com/docs/en/about-claude/pricing) and track spend on the [Cost](https://platform.claude.com/spending/cost) page in the Claude Console.
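
To check whether a workload fits within your credits, you can estimate its monthly cost. This rough sketch assumes per-token pricing and ignores prompt caching. The function name, token counts, and prices are hypothetical placeholders, so substitute your model’s rates from the pricing page.

```python
BATCH_DISCOUNT = 0.5  # Message Batches cost 50 percent less.


def monthly_cost_usd(
    runs: int,
    input_tokens: int,
    output_tokens: int,
    input_price: float,   # USD per million input tokens
    output_price: float,  # USD per million output tokens
    batch: bool = False,
) -> float:
    """Hypothetical helper: estimate monthly spend from average tokens per run."""
    cost = runs * (input_tokens * input_price + output_tokens * output_price) / 1_000_000
    return cost * (1 - BATCH_DISCOUNT) if batch else cost


# Placeholder workload and prices, not real rates.
workload = dict(runs=3_000, input_tokens=2_000, output_tokens=500,
                input_price=2.0, output_price=10.0)
print(f"Standard: ${monthly_cost_usd(**workload):.2f}")           # Standard: $27.00
print(f"Batch: ${monthly_cost_usd(**workload, batch=True):.2f}")  # Batch: $13.50
```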

## Related

* [Rate limits and spend limits](https://platform.claude.com/docs/en/api/rate-limits)
* [Workspaces](https://platform.claude.com/docs/en/manage-claude/workspaces)
* [Pricing](https://platform.claude.com/docs/en/about-claude/pricing)
* [Help Center: API credits for Max, Ultra, and Team plans](https://support.claude.com/en/articles/17154008)