---
title: Model deprecations
url: https://platform.claude.com/docs/en/about-claude/model-deprecations
description: See which Claude models are active, deprecated, or retired, and find retirement dates and recommended replacements for models and API parameters.
---

As safer and more capable models launch, Anthropic regularly retires older ones. Applications relying on Claude models might need occasional updates to keep working.

This page lists all API deprecations, along with recommended replacements.

## Overview

Anthropic uses the following terms to describe the model lifecycle:

* **Active:** The model is fully supported and recommended for use.
* **Legacy:** The model will no longer receive updates and might be deprecated in the future.
* **Deprecated:** The model is still functional but no longer recommended. Anthropic provides a recommended replacement and assigns a retirement date.
* **Retired:** The model is no longer available for use. Requests to retired models fail.

<Warning>
  Deprecated models are likely to be less reliable than active models. Move workloads to active models to maintain the highest level of support and reliability.
</Warning>
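
If you track model status in your own tooling, the four lifecycle states reduce to two questions: does the model still answer requests, and do you need to migrate? The following is a minimal sketch of that mapping. The `Lifecycle` enum and both helper functions are hypothetical names, not part of any Anthropic SDK.

```python
from enum import Enum


class Lifecycle(Enum):
    """Hypothetical enum that mirrors the four lifecycle terms."""

    ACTIVE = "Active"
    LEGACY = "Legacy"
    DEPRECATED = "Deprecated"
    RETIRED = "Retired"


def accepts_requests(state: Lifecycle) -> bool:
    # Only retired models are described as failing requests.
    return state is not Lifecycle.RETIRED


def needs_migration(state: Lifecycle) -> bool:
    # Deprecated models are no longer recommended; retired models are gone.
    return state in (Lifecycle.DEPRECATED, Lifecycle.RETIRED)
```

A deprecated model returns `True` from both functions, which marks the window in which you can migrate without downtime.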

The dates on this page apply to Anthropic-operated platforms: the Claude API, [Claude Platform on AWS](https://platform.claude.com/docs/en/build-with-claude/claude-platform-on-aws), [Claude Models on Google Cloud (Anthropic managed)](https://platform.claude.com/docs/en/build-with-claude/claude-models-on-google-cloud/anthropic-managed), and [Microsoft Foundry](https://platform.claude.com/docs/en/build-with-claude/claude-in-microsoft-foundry). Where one of these platforms has a different date for a model, this page gives that date with the platform’s name.

Claude Models on Google Cloud (Google managed) and Amazon Bedrock are partner-operated platforms. They set their own retirement schedules, so a model’s lifecycle status and dates can differ there. See the [Amazon Bedrock (`bedrock-mantle`)](https://platform.claude.com/docs/en/build-with-claude/claude-in-amazon-bedrock#supported-models), [Amazon Bedrock (`bedrock-runtime`)](https://platform.claude.com/docs/en/build-with-claude/claude-on-amazon-bedrock-legacy#api-model-ids), and [Claude Models on Google Cloud (Google managed)](https://platform.claude.com/docs/en/build-with-claude/claude-models-on-google-cloud/google-managed#api-model-ids) model tables.

## Migrating to replacements

When a model is deprecated, migrate all usage to its [recommended replacement](https://platform.claude.com/docs/en/about-claude/model-deprecations#deprecation-history) or another active model before the retirement date. After the model is retired, requests to it fail. On the Claude API, the Messages API returns a [404 `not_found_error`](https://platform.claude.com/docs/en/api/errors#http-errors).
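
To surface this failure clearly in logs or alerts, you can check for the status code and error type together. This is a minimal sketch, assuming the response body is JSON with the error type at `error.type`; confirm the shape against the errors reference. `is_not_found_error` is a hypothetical helper.

```python
import json


def is_not_found_error(status_code: int, body: str) -> bool:
    """Hypothetical helper: True for a 404 whose error type is not_found_error."""
    if status_code != 404:
        return False
    try:
        payload = json.loads(body)
    except json.JSONDecodeError:
        # The body isn't JSON, so the error type can't be read.
        return False
    # Assumption: the error type is nested under "error" -> "type".
    error = payload.get("error") if isinstance(payload, dict) else None
    return isinstance(error, dict) and error.get("type") == "not_found_error"
```

This check alone can’t tell a retired model from another missing resource, such as a misspelled model ID, so log the requested model ID alongside the error.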

To measure how a replacement model performs on your tasks, test your applications with it thoroughly, well before the retirement date.
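
One way to run that comparison is to send the same prompts to both models and score each response with a pass/fail check. The sketch below assumes you supply your own `call_model(model, prompt)` function; `pass_rate`, `compare_models`, the stub, and the test cases are all hypothetical.

```python
from typing import Callable, Dict, Sequence, Tuple

CallModel = Callable[[str, str], str]      # (model ID, prompt) -> response text
Case = Tuple[str, Callable[[str], bool]]   # (prompt, pass/fail check)


def pass_rate(call_model: CallModel, model: str, cases: Sequence[Case]) -> float:
    # Fraction of cases whose response satisfies its check.
    passed = sum(check(call_model(model, prompt)) for prompt, check in cases)
    return passed / len(cases)


def compare_models(
    call_model: CallModel, models: Sequence[str], cases: Sequence[Case]
) -> Dict[str, float]:
    # Run the identical case set against every model.
    return {model: pass_rate(call_model, model, cases) for model in models}


def stub_call(model: str, prompt: str) -> str:
    # Hypothetical stand-in for a real API call; always answers "4".
    return "4"


cases = [
    ("What is 2 + 2?", lambda text: "4" in text),
    ("What is 3 + 3?", lambda text: "6" in text),
]
scores = compare_models(
    stub_call, ["claude-opus-4-5-20251101", "claude-opus-5-6"], cases
)
print(scores)
```

Replace the stub with a real call and draw the cases from your production prompts so the scores reflect your workload.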

For specific instructions on migrating to the latest Claude models, see [Migration guides](https://platform.claude.com/docs/en/about-claude/models/migration-guide).

## Notifications

Before a model retires, Anthropic announces the retirement on this page. Anthropic also emails customers with active deployments of that model on the Claude API. If you use a cloud platform, even one that Anthropic operates, check [which retirement dates apply to you](https://platform.claude.com/docs/en/about-claude/model-deprecations#overview) instead of relying on an email. For publicly released models, Anthropic gives at least 60 days’ notice before retirement.
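
The 60-day minimum gives you a lower bound for planning. This short sketch, with hypothetical helper names, computes the earliest retirement date for a given announcement date and the days left before a published retirement date. It uses the Claude Opus 4.5 dates from this page as input.

```python
from datetime import date, timedelta

MIN_NOTICE = timedelta(days=60)  # minimum notice for publicly released models


def earliest_retirement(announced: date) -> date:
    """Hypothetical helper: the soonest a model could retire after notice."""
    return announced + MIN_NOTICE


def days_left(retirement: date, today: date) -> int:
    """Hypothetical helper: days until retirement (negative once it has passed)."""
    return (retirement - today).days


# Claude Opus 4.5 was deprecated on November 23, 2026.
print(earliest_retirement(date(2026, 11, 23)))  # prints 2027-01-22
```

Treat the computed date as a floor only. The published retirement date for your platform is the one that applies.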

## Auditing model usage

To find where you still use deprecated models, export an audit of your API usage:

1. Go to the [Usage](https://platform.claude.com/spending/api-usage) page in Claude Console.
2. Click **Export**.
3. Review the downloaded CSV to see usage broken down by API key and model.

The audit shows which API keys still send requests to deprecated models, so you can prioritize those updates before the retirement date.

## Best practices

1. Regularly check the documentation for updates on model deprecations.
2. Test your applications with newer models well before the retirement date of your current model.
3. Update your code to use the recommended replacement model as soon as possible.
4. Contact the support team if you need help with migration or have any questions.
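
Updating to a replacement is simpler when the model ID lives in one place. A minimal sketch, assuming a hypothetical `CLAUDE_MODEL` environment variable that your own application defines (not a variable read by the API or SDKs):

```python
import os
from typing import Mapping, Optional

DEFAULT_MODEL = "claude-opus-5-6"  # example default; pick an active model


def configured_model(env: Optional[Mapping[str, str]] = None) -> str:
    """Hypothetical helper: return the model ID from config, or the default."""
    env = os.environ if env is None else env
    # CLAUDE_MODEL is an assumed, application-defined variable name.
    return env.get("CLAUDE_MODEL") or DEFAULT_MODEL
```

With this pattern, you can point a test environment at a newer model without changing code, then update the default once testing passes.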

## Deprecation downsides and mitigations

Anthropic currently deprecates and retires models to ensure capacity for new model releases. This comes with downsides:

* Users who value specific models must migrate to new versions.
* Researchers lose access to models for ongoing and comparative studies.
* Model retirement introduces risks related to safety and model welfare.

Anthropic hopes to make past models publicly available again at some point. In the meantime, Anthropic has committed to preserving model weights long term and to other measures that help mitigate these impacts. For more details, see [Commitments on Model Deprecation and Preservation](https://www.anthropic.com/research/deprecation-commitments).

## Model status

The following table lists the status of current and recently retired models:

| API model name | Current state | Deprecated | Tentative retirement date |
| :---- | :---- | :---- | :---- |
| claude-fable-5-2 | Active | N/A | Not sooner than November 9, 2027 |
| claude-mythos-5-2 | Active | N/A | Not sooner than November 9, 2027 |
| claude-fable-5-1 | Active | N/A | Not sooner than September 1, 2027 |
| claude-mythos-5-1 | Active | N/A | Not sooner than September 1, 2027 |
| claude-fable-5 | Active | N/A | Not sooner than June 9, 2027 |
| claude-mythos-5 | Active | N/A | Not sooner than June 9, 2027 |
| claude-mythos-preview | Deprecated | June 9, 2026 | To be announced |
| claude-opus-5-6 | Active | N/A | Not sooner than December 21, 2027 |
| claude-opus-5-5 | Active | N/A | Not sooner than September 22, 2027 |
| claude-opus-5 | Active | N/A | Not sooner than July 24, 2027 |
| claude-opus-4-8 | Active | N/A | Not sooner than May 28, 2027 |
| claude-opus-4-7 | Active | N/A | Not sooner than April 16, 2027 |
| claude-opus-4-6 | Active | N/A | Not sooner than February 5, 2027 |
| claude-opus-4-5-20251101 | Deprecated | November 23, 2026 | January 22, 2027 |
| claude-opus-4-1-20250805 | Retired | June 5, 2026 | August 5, 2026 |
| claude-opus-4-20250514 | Retired | April 14, 2026 | June 15, 2026 |
| claude-sonnet-5-6 | Active | N/A | Not sooner than December 21, 2027 |
| claude-sonnet-5-5 | Active | N/A | Not sooner than September 28, 2027 |
| claude-sonnet-5 | Active | N/A | Not sooner than June 30, 2027 |
| claude-sonnet-4-6 | Active | N/A | Not sooner than February 17, 2027 |
| claude-sonnet-4-5-20250929 | Retired | September 30, 2026 | November 30, 2026 |
| claude-sonnet-4-20250514 | Retired | April 14, 2026 | June 15, 2026 |
| claude-3-7-sonnet-20250219 | Retired | October 28, 2025 | February 19, 2026 |
| claude-haiku-5-5 | Active | N/A | Not sooner than October 7, 2027 |
| claude-haiku-4-5-20251001 | Active | N/A | Not sooner than October 15, 2026 |
| claude-3-5-haiku-20241022 | Retired | December 19, 2025 | February 19, 2026 |
| claude-3-haiku-20240307 | Retired | February 19, 2026 | April 20, 2026 |
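
The retirement column holds three kinds of values: a fixed date, a lower bound (“Not sooner than”), or no date yet. If you copy these values into your own tracking, keep that distinction. The sketch below is one way to parse a cell; `parse_retirement` is a hypothetical helper, and it assumes English month names.

```python
from datetime import date, datetime
from typing import Optional, Tuple

FLOOR_PREFIX = "Not sooner than "


def parse_retirement(cell: str) -> Tuple[Optional[date], bool]:
    """Hypothetical helper: return (date, is_lower_bound) for a table cell."""
    is_floor = cell.startswith(FLOOR_PREFIX)
    text = cell[len(FLOOR_PREFIX):] if is_floor else cell
    try:
        # Assumes the "Month day, year" format used in the table.
        return datetime.strptime(text, "%B %d, %Y").date(), is_floor
    except ValueError:
        # Covers cells without a date, such as "To be announced".
        return None, False
```

A lower bound is the earliest possible retirement date, not a scheduled one, so it can pass while the model remains active.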

## Deprecation history

All deprecations are listed in the following sections, with the most recent announcements first.

### 2026-11-23: Claude Opus 4.5 model

On November 23, 2026, Anthropic notified developers using Claude Opus 4.5 of its upcoming retirement on the Claude API.

| Retirement date | Deprecated model | Recommended replacement |
| ----- | ----- | ----- |
| January 22, 2027 | `claude-opus-4-5-20251101` | `claude-opus-5-6` or `claude-opus-5-5` |

The same date applies on Claude Models on Google Cloud (Anthropic managed) and Claude Platform on AWS. On Microsoft Foundry, Claude Opus 4.5 retires on February 22, 2027, for Azure subscriptions that sent requests to it before January 22, 2027. For other subscriptions, the date in the preceding table applies. [Partner-operated platforms](https://platform.claude.com/docs/en/about-claude/model-deprecations#overview) set their own dates.

This retirement also covers `claude-opus-4-5`, the dateless ID for the same model.
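
The per-platform rules for Claude Opus 4.5 can be written as a small decision function. This is a sketch only: the platform strings, the function name, and the `used_before_cutoff` flag are hypothetical labels for the cases described in this section.

```python
from datetime import date
from typing import Optional

STANDARD = date(2027, 1, 22)
FOUNDRY_EXTENDED = date(2027, 2, 22)

# Hypothetical labels for platforms that follow the standard date.
STANDARD_PLATFORMS = {"claude-api", "platform-on-aws", "google-cloud-anthropic-managed"}


def opus_4_5_retirement(platform: str, used_before_cutoff: bool = False) -> Optional[date]:
    """Return the retirement date, or None if this page doesn't set it."""
    if platform == "microsoft-foundry":
        # used_before_cutoff: the Azure subscription sent requests to the
        # model before January 22, 2027.
        return FOUNDRY_EXTENDED if used_before_cutoff else STANDARD
    if platform in STANDARD_PLATFORMS:
        return STANDARD
    # Partner-operated (or unrecognized) platforms: check their own schedule.
    return None
```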

Move to Claude Opus 5.6. If your organization can’t meet that model’s [data retention requirement](https://platform.claude.com/docs/en/models/opus-5-6/migration-guide?from-model=opus-4-5#data-retention), move to [Claude Opus 5.5](https://platform.claude.com/docs/en/models/opus-5-5/overview) instead. The [Claude Opus 5.6 migration guide](https://platform.claude.com/docs/en/models/opus-5-6/migration-guide#migrating-from-claude-opus-45) lists what to change. Most of those changes also apply to Claude Opus 5.5. For how the two differ, see [What’s new in Claude Opus 5.6](https://platform.claude.com/docs/en/models/opus-5-6/whats-new-opus-5-6).

### 2026-09-30: Claude Sonnet 4.5 model

<Note>
  This model was retired on [Anthropic-operated platforms](https://platform.claude.com/docs/en/about-claude/model-deprecations#overview) on November 30, 2026. It is available as a deprecated model on [Amazon Bedrock (`bedrock-runtime`)](https://platform.claude.com/docs/en/build-with-claude/claude-on-amazon-bedrock-legacy#api-model-ids).
</Note>

On September 30, 2026, Anthropic notified developers using Claude Sonnet 4.5 of its upcoming retirement on the Claude API.

| Retirement date | Deprecated model | Recommended replacement |
| ----- | ----- | ----- |
| November 30, 2026 | `claude-sonnet-4-5-20250929` | `claude-sonnet-5-6` |

This retirement also covers `claude-sonnet-4-5`, the dateless ID for the same model.

To migrate, see the [Claude Sonnet 5.6 migration guide](https://platform.claude.com/docs/en/models/sonnet-5-6/migration-guide#migrating-from-sonnet-45).

If you use a platform other than the Claude API, see [which retirement dates apply](https://platform.claude.com/docs/en/about-claude/model-deprecations#overview).

### 2026-06-05: Claude Opus 4.1 model

<Note>
  This model was retired August 5, 2026.
</Note>

On June 5, 2026, Anthropic notified developers using Claude Opus 4.1 of its upcoming retirement on the Claude API.

| Retirement date | Deprecated model | Recommended replacement |
| ----- | ----- | ----- |
| August 5, 2026 | `claude-opus-4-1-20250805` | `claude-opus-4-8` |

### 2026-04-14: Claude Sonnet 4 and Claude Opus 4 models

<Note>
  These models were retired June 15, 2026.
</Note>

On April 14, 2026, Anthropic notified developers using Claude Sonnet 4 and Claude Opus 4 models of their upcoming retirement on the Claude API.

| Retirement date | Deprecated model | Recommended replacement |
| ----- | ----- | ----- |
| June 15, 2026 | `claude-sonnet-4-20250514` | `claude-sonnet-5-5` |
| June 15, 2026 | `claude-opus-4-20250514` | `claude-opus-4-8` |

### 2026-02-19: Claude Haiku 3 model

<Note>
  This model was retired April 20, 2026.
</Note>

On February 19, 2026, Anthropic notified developers using Claude Haiku 3 of its upcoming retirement on the Claude API.

| Retirement date | Deprecated model | Recommended replacement |
| ----- | ----- | ----- |
| April 20, 2026 | `claude-3-haiku-20240307` | `claude-haiku-4-5-20251001` |

### 2025-12-19: Claude Haiku 3.5 model

<Note>
  This model was retired February 19, 2026.
</Note>

On December 19, 2025, Anthropic notified developers using Claude Haiku 3.5 of its upcoming retirement on the Claude API.

| Retirement date | Deprecated model | Recommended replacement |
| ----- | ----- | ----- |
| February 19, 2026 | `claude-3-5-haiku-20241022` | `claude-haiku-4-5-20251001` |

### 2025-10-28: Claude Sonnet 3.7 model

<Note>
  This model was retired February 19, 2026.
</Note>

On October 28, 2025, Anthropic notified developers using Claude Sonnet 3.7 of its upcoming retirement on the Claude API.

| Retirement date | Deprecated model | Recommended replacement |
| ----- | ----- | ----- |
| February 19, 2026 | `claude-3-7-sonnet-20250219` | `claude-sonnet-5-5` |

### 2025-08-13: Claude Sonnet 3.5 models

<Note>
  These models were retired October 28, 2025.
</Note>

On August 13, 2025, Anthropic notified developers using Claude Sonnet 3.5 models of their upcoming retirement.

| Retirement date | Deprecated model | Recommended replacement |
| ----- | ----- | ----- |
| October 28, 2025 | `claude-3-5-sonnet-20240620` | `claude-sonnet-5-5` |
| October 28, 2025 | `claude-3-5-sonnet-20241022` | `claude-sonnet-5-5` |

### 2025-06-30: Claude Opus 3 model

<Note>
  This model was retired January 5, 2026.
</Note>

On June 30, 2025, Anthropic notified developers using Claude Opus 3 of its upcoming retirement.

| Retirement date | Deprecated model | Recommended replacement |
| ----- | ----- | ----- |
| January 5, 2026 | `claude-3-opus-20240229` | `claude-opus-4-8` |

### 2025-01-21: Claude 2, Claude 2.1, and Claude Sonnet 3 models

<Note>
  These models were retired July 21, 2025.
</Note>

On January 21, 2025, Anthropic notified developers using Claude 2, Claude 2.1, and Claude Sonnet 3 models of their upcoming retirements.

| Retirement date | Deprecated model | Recommended replacement |
| ----- | ----- | ----- |
| July 21, 2025 | `claude-2.0` | `claude-opus-4-8` |
| July 21, 2025 | `claude-2.1` | `claude-opus-4-8` |
| July 21, 2025 | `claude-3-sonnet-20240229` | `claude-sonnet-5-5` |

### 2024-09-04: Claude 1 and Instant models

<Note>
  These models were retired November 6, 2024.
</Note>

On September 4, 2024, Anthropic notified developers using Claude 1 and Instant models of their upcoming retirements.

| Retirement date | Deprecated model | Recommended replacement |
| ----- | ----- | ----- |
| November 6, 2024 | `claude-1.0` | `claude-haiku-4-5-20251001` |
| November 6, 2024 | `claude-1.1` | `claude-haiku-4-5-20251001` |
| November 6, 2024 | `claude-1.2` | `claude-haiku-4-5-20251001` |
| November 6, 2024 | `claude-1.3` | `claude-haiku-4-5-20251001` |
| November 6, 2024 | `claude-instant-1.0` | `claude-haiku-4-5-20251001` |
| November 6, 2024 | `claude-instant-1.1` | `claude-haiku-4-5-20251001` |
| November 6, 2024 | `claude-instant-1.2` | `claude-haiku-4-5-20251001` |
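
The history tables can be collected into a lookup for migration scripts. This sketch covers a subset of the entries, plus the two dateless IDs and the data retention choice for Claude Opus 4.5. `recommended_replacement` and `meets_data_retention` are hypothetical names, and the mapping is a snapshot that you would need to keep in sync with this page.

```python
from typing import Optional

# Dateless IDs that retire together with their dated counterparts.
ALIASES = {
    "claude-opus-4-5": "claude-opus-4-5-20251101",
    "claude-sonnet-4-5": "claude-sonnet-4-5-20250929",
}

# Partial snapshot of the recommended replacements.
REPLACEMENTS = {
    "claude-sonnet-4-5-20250929": "claude-sonnet-5-6",
    "claude-opus-4-1-20250805": "claude-opus-4-8",
    "claude-sonnet-4-20250514": "claude-sonnet-5-5",
    "claude-opus-4-20250514": "claude-opus-4-8",
    "claude-3-haiku-20240307": "claude-haiku-4-5-20251001",
    "claude-3-5-haiku-20241022": "claude-haiku-4-5-20251001",
    "claude-3-7-sonnet-20250219": "claude-sonnet-5-5",
}


def recommended_replacement(model: str, meets_data_retention: bool = True) -> Optional[str]:
    """Hypothetical helper: return the replacement ID, or None if not listed."""
    model = ALIASES.get(model, model)
    if model == "claude-opus-4-5-20251101":
        # Opus 5.6 has a data retention requirement; Opus 5.5 is the fallback.
        return "claude-opus-5-6" if meets_data_retention else "claude-opus-5-5"
    return REPLACEMENTS.get(model)
```

Swapping the ID is only part of a migration, so review the relevant migration guide for other changes.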

## API parameter deprecations

Anthropic occasionally deprecates request parameters that no longer apply to current models. A new model can reject a deprecated parameter, and a new [API version](https://platform.claude.com/docs/en/api/versioning) can remove it for every model.

| Parameter | Status | Behavior | Recommended replacement |
| ----- | ----- | ----- | ----- |
| `temperature`, `top_p`, `top_k` | Removed in [API version `2026-10-21`](https://platform.claude.com/docs/en/api/migration-2026-10-21#sampling-parameters) | On API version `2026-10-21`, returns a 400 error. On earlier API versions, returns a 400 error when set to a non-default value on Claude 4.7 and later models and [Claude Mythos Preview](https://anthropic.com/glasswing). | Omit these parameters and use [prompting](https://platform.claude.com/docs/en/build-with-claude/prompt-engineering/claude-prompting-best-practices) to guide model behavior. |
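
If many call sites still set these sampling parameters, you can remove them in one place before sending the request. A minimal sketch, assuming your request body is a plain dictionary; `drop_sampling_params` and the sample values are hypothetical.

```python
from typing import Any, Dict

REMOVED_PARAMS = frozenset({"temperature", "top_p", "top_k"})


def drop_sampling_params(request: Dict[str, Any]) -> Dict[str, Any]:
    """Hypothetical helper: return a shallow copy without the removed parameters."""
    return {key: value for key, value in request.items() if key not in REMOVED_PARAMS}


# Example request body with illustrative values.
old_request = {
    "model": "claude-opus-5-6",
    "max_tokens": 1024,
    "temperature": 0.2,
    "top_k": 40,
    "messages": [{"role": "user", "content": "Summarize this report."}],
}
new_request = drop_sampling_params(old_request)
print(sorted(new_request))  # prints ['max_tokens', 'messages', 'model']
```

Dropping a parameter also drops the behavior it was tuning, so state that intent (for example, concise or consistent wording) in the prompt instead.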

For migration steps, see [Migration guides](https://platform.claude.com/docs/en/about-claude/models/migration-guide).