---
title: Pricing
url: https://platform.claude.com/docs/en/about-claude/pricing
description: Learn about Anthropic's pricing structure for models and features
---

This page provides detailed pricing information for Anthropic’s models and features. All prices are in USD.

For the most current pricing information, see the [Claude pricing](https://claude.com/pricing) page.

## Model pricing

The following table shows pricing for all Claude models:

| Model | Base input tokens | 5m cache writes | 1h cache writes | Cache hits and refreshes | Output tokens |
| :---- | :---- | :---- | :---- | :---- | :---- |
| Claude Fable 5.2 | $8 / MTok | $10 / MTok | $16 / MTok | $0.20 / MTok<sup>1</sup> | $40 / MTok |
| Claude Mythos 5.2 ([limited availability](https://support.claude.com/articles/14604842)) | $8 / MTok | $10 / MTok | $16 / MTok | $0.20 / MTok<sup>1</sup> | $40 / MTok |
| Claude Fable 5.1 | $10 / MTok | $12.50 / MTok | $20 / MTok | $0.25 / MTok<sup>1</sup> | $50 / MTok |
| Claude Mythos 5.1 ([limited availability](https://support.claude.com/articles/14604842)) | $10 / MTok | $12.50 / MTok | $20 / MTok | $0.25 / MTok<sup>1</sup> | $50 / MTok |
| Claude Fable 5 | $10 / MTok | $12.50 / MTok | $20 / MTok | $1 / MTok | $50 / MTok |
| Claude Mythos 5 ([limited availability](https://support.claude.com/articles/14604842)) | $10 / MTok | $12.50 / MTok | $20 / MTok | $1 / MTok | $50 / MTok |
| Claude Opus 5.6 | $4 / MTok | $5 / MTok | $8 / MTok | $0.20 / MTok<sup>2</sup> | $20 / MTok |
| Claude Opus 5.5 | $4 / MTok | $5 / MTok | $8 / MTok | $0.20 / MTok<sup>2</sup> | $20 / MTok |
| Claude Opus 5 | $5 / MTok | $6.25 / MTok | $10 / MTok | $0.50 / MTok | $25 / MTok |
| Claude Opus 4.8 | $5 / MTok | $6.25 / MTok | $10 / MTok | $0.50 / MTok | $25 / MTok |
| Claude Opus 4.7 | $5 / MTok | $6.25 / MTok | $10 / MTok | $0.50 / MTok | $25 / MTok |
| Claude Opus 4.6 | $5 / MTok | $6.25 / MTok | $10 / MTok | $0.50 / MTok | $25 / MTok |
| Claude Opus 4.5 | $5 / MTok | $6.25 / MTok | $10 / MTok | $0.50 / MTok | $25 / MTok |
| Claude Opus 4.1 ([retired, except on Claude Models on Google Cloud (Google managed) and Bedrock](https://platform.claude.com/docs/en/about-claude/model-deprecations)) | $15 / MTok | $18.75 / MTok | $30 / MTok | $1.50 / MTok | $75 / MTok |
| Claude Opus 4 ([retired, except on Claude Models on Google Cloud (Google managed)](https://platform.claude.com/docs/en/about-claude/model-deprecations)) | $15 / MTok | $18.75 / MTok | $30 / MTok | $1.50 / MTok | $75 / MTok |
| Claude Sonnet 5.6 | $2 / MTok | $2.50 / MTok | $4 / MTok | $0.10 / MTok<sup>2</sup> | $10 / MTok |
| Claude Sonnet 5.5 | $2 / MTok | $2.50 / MTok | $4 / MTok | $0.10 / MTok<sup>2</sup> | $10 / MTok |
| Claude Sonnet 5 | $2 / MTok<sup>3</sup> | $2.50 / MTok | $4 / MTok | $0.20 / MTok | $10 / MTok<sup>3</sup> |
| Claude Sonnet 4.6 | $3 / MTok | $3.75 / MTok | $6 / MTok | $0.30 / MTok | $15 / MTok |
| Claude Sonnet 4.5 ([retired, except on Amazon Bedrock (bedrock-runtime)](https://platform.claude.com/docs/en/about-claude/model-deprecations)) | $3 / MTok | $3.75 / MTok | $6 / MTok | $0.30 / MTok | $15 / MTok |
| Claude Sonnet 4 ([retired, except on Claude Models on Google Cloud (Google managed)](https://platform.claude.com/docs/en/about-claude/model-deprecations)) | $3 / MTok | $3.75 / MTok | $6 / MTok | $0.30 / MTok | $15 / MTok |
| Claude Haiku 5.5 (for prompts up to 100,000 tokens) | $0.10 / MTok | $0.125 / MTok | $0.20 / MTok | $0.01 / MTok | $0.50 / MTok |
| Claude Haiku 5.5 (for prompts over 100,000 tokens) | $0.50 / MTok | $0.625 / MTok | $1 / MTok | $0.05 / MTok | $2.50 / MTok |
| Claude Haiku 4.5 | $1 / MTok | $1.25 / MTok | $2 / MTok | $0.10 / MTok | $5 / MTok |

*<sup>1 Cache hits and refreshes on Claude Fable 5.2, Claude Mythos 5.2, Claude Fable 5.1, and Claude Mythos 5.1 are priced at 0.025x the base input price.</sup>*

*<sup>2 Cache hits and refreshes on Claude Opus 5.6, Claude Opus 5.5, Claude Sonnet 5.6, and Claude Sonnet 5.5 are priced at 0.05x the base input price.</sup>*

*<sup>All other models use the standard 0.1x multiplier.</sup>*

*<sup>3 The $2/$10 per million input/output token pricing for Claude Sonnet 5, announced at launch as introductory pricing through August 31, 2026, is now the standard price. The previously scheduled increase to $3/$15 per million input/output tokens on September 1, 2026 will not occur.</sup>*

* **MTok:** Million tokens. $5 / MTok is $5 for every million tokens.
* **5m cache writes:** Writing a prompt prefix to the 5-minute prompt cache.
* **1h cache writes:** Writing a prompt prefix to the 1-hour prompt cache.
* **Cache hits and refreshes:** Reading a prompt prefix from the prompt cache, which also refreshes it.
* **Limited availability:** Available only to organizations verified through Anthropic’s verification programs, such as the [Cyber Verification Program](https://support.claude.com/articles/14604842). To request access, apply to the program that covers your use case.
* **Retired:** May still be available on other cloud platforms. See [Model deprecations](https://platform.claude.com/docs/en/about-claude/model-deprecations) for more.
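
To estimate what a request costs, multiply each token category by its per-MTok price and add the results. The following is a minimal sketch that uses the Claude Sonnet 4.6 row. The `request_cost` helper, the category names, and the token counts are hypothetical, and the sketch assumes that each token falls into exactly one category.

```python
from decimal import Decimal

MTOK = Decimal(1_000_000)

# USD per MTok, copied from the Claude Sonnet 4.6 row. Key names are hypothetical.
SONNET_4_6 = {
    "input": Decimal("3"),
    "cache_write_5m": Decimal("3.75"),
    "cache_write_1h": Decimal("6"),
    "cache_read": Decimal("0.30"),
    "output": Decimal("15"),
}


def request_cost(prices, tokens):
    """Hypothetical helper: sum of (token count x per-MTok price) in USD."""
    # Assumption: categories do not overlap, so cached tokens are not also "input".
    return sum(prices[name] * count for name, count in tokens.items()) / MTOK


cost = request_cost(SONNET_4_6, {"input": 2_000, "cache_read": 50_000, "output": 1_000})
print(f"${cost:.3f}")  # $0.036
```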

Claude 4.7 and later models and Claude Mythos Preview use a newer tokenizer that contributes to their improved performance on a wide range of tasks. This tokenizer produces approximately 30% more tokens for the same text. The exact increase depends on the content and workload shape. Claude Sonnet 4.6 and earlier models use the previous tokenizer.
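
Because the token count changes between tokenizers, compare models on the same text rather than on per-token price alone. The following rough sketch compares input cost on Claude Sonnet 4.6 and Claude Sonnet 5, assuming a flat 30% increase. The `input_cost` helper and the text size are hypothetical, and your actual increase may differ.

```python
from decimal import Decimal

# Assumption: a flat 30% increase. The real figure varies with content.
NEW_TOKENIZER_FACTOR = Decimal("1.30")


def input_cost(tokens, usd_per_mtok):
    """Hypothetical helper: input cost in USD."""
    return tokens * usd_per_mtok / 1_000_000


old_tokens = 1_000_000  # hypothetical text, counted with the previous tokenizer
sonnet_4_6 = input_cost(old_tokens, Decimal("3"))
sonnet_5 = input_cost(old_tokens * NEW_TOKENIZER_FACTOR, Decimal("2"))
print(f"${sonnet_4_6:.2f} vs ${sonnet_5:.2f}")  # $3.00 vs $2.60
```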

## Cloud platform pricing

This section covers partner-operated cloud platforms, where the cloud provider invoices you. For Anthropic-operated cloud platforms billed through a marketplace, see [Claude Platform on AWS pricing](https://platform.claude.com/docs/en/about-claude/pricing#claude-platform-on-aws-pricing), [Claude Models on Google Cloud (Anthropic managed) billing](https://platform.claude.com/docs/en/build-with-claude/claude-models-on-google-cloud/anthropic-managed#billing), and [Claude in Microsoft Foundry pricing](https://platform.claude.com/docs/en/about-claude/pricing#claude-in-microsoft-foundry-pricing).

For official pricing on [Claude Models on Google Cloud (Google managed)](https://platform.claude.com/docs/en/build-with-claude/claude-models-on-google-cloud/google-managed) and [Amazon Bedrock](https://platform.claude.com/docs/en/build-with-claude/claude-in-amazon-bedrock), visit:

* [Claude Models on Google Cloud (Google managed) pricing](https://cloud.google.com/vertex-ai/generative-ai/pricing#claude-models)
* [Amazon Bedrock pricing](https://aws.amazon.com/bedrock/pricing/)

<Note>
  **Regional and multi-region endpoint pricing for Claude 4.5 and later models**

  Starting with Claude Sonnet 4.5, Haiku 4.5, and Opus 4.5:

  * **Bedrock** offers two endpoint types: global endpoints (dynamic routing for maximum availability) and regional endpoints (guaranteed data routing through specific geographic regions).
  * **Claude Models on Google Cloud (Google managed)** offers global endpoints and multi-region endpoints (dynamic routing within a geographic area) for these models, and regional endpoints for Claude Sonnet 4.6 and earlier models.

  Regional and multi-region endpoints include a 10 percent premium over global endpoints. The Claude API (first-party) is global by default; for first-party data residency options and pricing, see [Data residency pricing](https://platform.claude.com/docs/en/about-claude/pricing#data-residency-pricing).

  For implementation details and code examples:

  * Amazon Bedrock global versus regional endpoints: [Claude in Amazon Bedrock (`bedrock-mantle`)](https://platform.claude.com/docs/en/build-with-claude/claude-in-amazon-bedrock#regions) or [Claude on Amazon Bedrock (`bedrock-runtime`)](https://platform.claude.com/docs/en/build-with-claude/claude-on-amazon-bedrock-legacy#global-vs-regional-endpoints), depending on whether you call `bedrock-mantle` or `bedrock-runtime`
  * Google Cloud global, multi-region, and regional endpoints: [Claude Models on Google Cloud (Google managed)](https://platform.claude.com/docs/en/build-with-claude/claude-models-on-google-cloud/google-managed#global-multi-region-and-regional-endpoints)
</Note>

## Claude Platform on AWS pricing

[Claude Platform on AWS](https://platform.claude.com/docs/en/build-with-claude/claude-platform-on-aws) bills through AWS Marketplace using Claude Consumption Units (CCUs). Anthropic rates your token usage in USD at standard per-model, per-feature rates, applies any negotiated discount, converts the result to CCUs at $0.01 USD per CCU, and reports the CCU quantity to AWS Marketplace hourly. Your AWS bill shows a single CCU line item.

| Concept | Details |
| ----- | ----- |
| **Billing unit** | Claude Consumption Unit (CCU) |
| **CCU price** | $0.01 USD per CCU (fixed; discounts apply at token-to-CCU conversion, not to the CCU price) |
| **Conversion** | Token usage rated in USD at standard per-model, per-feature rates (same as [Model pricing](https://platform.claude.com/docs/en/about-claude/pricing#model-pricing)), then converted to CCUs at $0.01 USD per CCU |
| **Billing cadence** | Hourly metering to AWS Marketplace; monthly invoices |
| **Payment model** | Arrears only (postpaid); no prepaid credits |
| **Discounts** | Applied as fewer CCUs metered |
| **Tax** | Pre-tax metering; AWS Marketplace handles tax |
| **Cost visibility** | Real-time breakdown in the Claude Console (access through the AWS Console); AWS Cost Explorer shows aggregated CCU |

**CCU:** Claude Consumption Unit. A CCU is a unit of measure used solely for Marketplace Platform invoicing. If Customer accesses the Services through certain Marketplace Platforms (for example, Claude Platform on AWS), usage is invoiced in Claude Consumption Units (“CCU”) rather than per MTok. One hundred (100) CCU represents $1.00 USD of fees owed for the Services, calculated at the applicable prices in the [API section of the Claude pricing page](https://claude.com/pricing#api), after application of any discounts.
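
The conversion can be sketched as follows: rate the usage in USD, apply the discount, then divide by the fixed CCU price. The `usd_to_ccu` helper, the usage volumes, and the 10% discount are hypothetical, and the sketch ignores any rounding that metering might apply.

```python
from decimal import Decimal

CCU_PRICE_USD = Decimal("0.01")  # fixed; discounts never change this value


def usd_to_ccu(list_usd, discount=Decimal("0")):
    """Hypothetical helper: discount the USD amount, then convert it to CCUs."""
    # Assumption: no rounding of fractional CCUs.
    return list_usd * (1 - discount) / CCU_PRICE_USD


# Hypothetical usage on Claude Opus 4.8: 2 MTok input at $5, 0.5 MTok output at $25.
list_usd = 2 * Decimal("5") + Decimal("0.5") * Decimal("25")
print(f"{usd_to_ccu(list_usd):.0f} CCU")                   # 2250 CCU
print(f"{usd_to_ccu(list_usd, Decimal('0.10')):.0f} CCU")  # 2025 CCU
```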

### Inference geography

For Claude 4.6 and later models, using `inference_geo: "us"` applies a 1.1x pricing multiplier. `inference_geo: "global"` (default) uses standard pricing. See [Data residency](https://platform.claude.com/docs/en/manage-claude/data-residency) for details.

### Private offers

When you sign up on the AWS Console **Claude Platform on AWS** service page, the AWS Console looks up any private offer associated with your account and prompts you to accept it in AWS Marketplace. Contact your Anthropic account representative for private offer terms.

<Note>
  If you have an existing Amazon Bedrock private offer, contact your Anthropic or AWS account representative before getting started with Claude Platform on AWS to ensure your discounts are applied correctly. Discounts cannot be applied retroactively to usage incurred before your private offer is accepted.
</Note>

## Claude in Microsoft Foundry pricing

[Claude in Microsoft Foundry](https://platform.claude.com/docs/en/build-with-claude/claude-in-microsoft-foundry) bills through the Azure Marketplace using Claude Consumption Units (CCUs). Anthropic rates your token usage in USD at standard per-model, per-feature rates, applies any negotiated discount, converts the result to CCUs at $0.01 USD per CCU, and reports the CCU quantity to the Azure Marketplace hourly. Your Azure bill shows a single CCU line item.

| Concept | Details |
| ----- | ----- |
| **Billing unit** | Claude Consumption Unit (CCU) |
| **CCU price** | $0.01 USD per CCU (fixed; discounts apply at token-to-CCU conversion, not to the CCU price) |
| **Conversion** | Token usage rated in USD at standard per-model, per-feature rates (same as [Model pricing](https://platform.claude.com/docs/en/about-claude/pricing#model-pricing)), then converted to CCUs at $0.01 USD per CCU |
| **Billing cadence** | Hourly metering to the Azure Marketplace; monthly invoices |
| **Payment model** | Arrears only (postpaid); no prepaid credits |
| **Discounts** | Applied as fewer CCUs metered |
| **Tax** | Pre-tax metering; Azure Marketplace handles tax |
| **Cost visibility** | Azure Cost Management shows aggregated CCU |

**CCU:** Claude Consumption Unit. A CCU is a unit of measure used solely for Marketplace Platform invoicing. If Customer accesses the Services through certain Marketplace Platforms (for example, Claude Platform on AWS, Claude in Microsoft Foundry), usage is invoiced in Claude Consumption Units (“CCU”) rather than per MTok. One hundred (100) CCU represents $1.00 USD of fees owed for the Services, calculated at the applicable prices in the [API section of the Claude pricing page](https://claude.com/pricing#api), after application of any discounts.

### Inference geography

Deployments hosted on Azure can use the US Data Zone Standard deployment type, which keeps inference within the United States. This is equivalent to `inference_geo: "us"` on the Claude API and applies the same 1.1x pricing multiplier. See [Data residency](https://platform.claude.com/docs/en/manage-claude/data-residency) for details.

## Feature-specific pricing

### Prompt caching

Prompt caching reduces costs and latency by reusing previously processed portions of your prompt across API calls. Instead of reprocessing the same large system prompt, document, or conversation history on every request, the API reads from cache at a fraction of the standard input price.

You pay for a cache write when content is first stored, and for a cache read (hit) when a later request retrieves it. Each is priced relative to the model’s base input price:

| Cache operation | Multiplier | Duration |
| ----- | ----- | ----- |
| 5-minute cache write | 1.25x base input price | Cache valid for 5 minutes |
| 1-hour cache write | 2x base input price | Cache valid for 1 hour |
| Cache read (hit) | 0.025x to 0.1x base input price | Same duration as the preceding write |

What a cache hit costs depends on the model:

| Model | Cache hit multiplier | Cache hit price per million tokens |
| ----- | ----- | ----- |
| Claude Fable 5.2 and Claude Mythos 5.2 | 0.025x | $0.20 USD |
| Claude Fable 5.1 and Claude Mythos 5.1 | 0.025x | $0.25 USD |
| Claude Opus 5.6 and Claude Opus 5.5 | 0.05x | $0.20 USD |
| Claude Sonnet 5.6 and Claude Sonnet 5.5 | 0.05x | $0.10 USD |
| All other models | 0.1x | See [Model pricing](https://platform.claude.com/docs/en/about-claude/pricing#model-pricing) |

The 5-minute cache saves money after one read, and the 1-hour cache after two. Cache multipliers stack with other pricing modifiers, including the Batch API discount and data residency.
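
These break-even points follow from the multipliers. One write plus `n` reads costs `write + n * read` times the base price, while sending the same prefix uncached costs `n + 1` times the base price. The following minimal sketch finds the smallest `n` at which caching is cheaper. The `reads_to_save` helper is hypothetical, and it assumes that every later request hits the cache.

```python
from decimal import Decimal


def reads_to_save(write_multiplier, read_multiplier):
    """Hypothetical helper: fewest cache reads that make caching strictly cheaper."""
    # Assumptions: every later request is a hit, and read_multiplier is below 1.
    reads = 0
    while write_multiplier + reads * read_multiplier >= reads + 1:
        reads += 1
    return reads


print(reads_to_save(Decimal("1.25"), Decimal("0.1")))  # 1 (1.35x vs 2x uncached)
print(reads_to_save(Decimal("2"), Decimal("0.1")))     # 2 (2.2x vs 3x uncached)
```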

For setup, supported models, and code examples, see [Prompt caching](https://platform.claude.com/docs/en/build-with-claude/prompt-caching).

### Data residency pricing

For Claude 4.6 and later models, specifying US-only inference through the `inference_geo` parameter incurs a 1.1x multiplier on all token pricing categories, including input tokens, output tokens, cache writes, and cache reads. On Claude Haiku 5.5, the multiplier also applies to the higher prices for prompts over 100,000 tokens (see [Long context pricing](https://platform.claude.com/docs/en/about-claude/pricing#long-context-pricing)). Global routing (the default) uses standard pricing.

Whether the 1.1x multiplier applies depends on the platform:

* **Claude API (first-party), Claude Platform on AWS, and Claude Models on Google Cloud (Anthropic managed):** The multiplier applies.
* **Claude in Microsoft Foundry:** The multiplier applies to deployments that use the US Data Zone Standard deployment type (see [Inference geography](https://platform.claude.com/docs/en/about-claude/pricing#foundry-inference-geography)).
* **Claude Models on Google Cloud (Google managed) and Amazon Bedrock:** These partner-operated platforms have independent regional pricing. For their price lists, see the [Cloud platform pricing](https://platform.claude.com/docs/en/about-claude/pricing#cloud-platform-pricing) section.

Models earlier than Claude 4.6 don’t support the `inference_geo` parameter and always use standard pricing. On these models, a request that includes the parameter returns a 400 error.
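
As a minimal sketch, the following code derives US-only rates for Claude Sonnet 4.6 by scaling every token category. The `rates_for_geo` helper and the category names are hypothetical.

```python
from decimal import Decimal

GEO_MULTIPLIER = {"global": Decimal("1"), "us": Decimal("1.1")}

# Standard USD per MTok for Claude Sonnet 4.6. Key names are hypothetical.
STANDARD = {
    "input": Decimal("3"),
    "output": Decimal("15"),
    "cache_write_5m": Decimal("3.75"),
    "cache_read": Decimal("0.30"),
}


def rates_for_geo(rates, inference_geo="global"):
    """Hypothetical helper: apply the residency multiplier to every category."""
    multiplier = GEO_MULTIPLIER[inference_geo]
    return {name: price * multiplier for name, price in rates.items()}


us_rates = rates_for_geo(STANDARD, "us")
print(f"${us_rates['input']:.2f} in, ${us_rates['output']:.2f} out")  # $3.30 in, $16.50 out
```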

For more information, see [Data residency](https://platform.claude.com/docs/en/manage-claude/data-residency).

### Fast mode pricing

[Fast mode](https://platform.claude.com/docs/en/build-with-claude/fast-mode) provides up to 2.5x higher output tokens per second at premium pricing. The following prices apply across the full context window, including requests over 200k input tokens:

| Model | Input | Output |
| ----- | ----- | ----- |
| Claude Fable 5.2 | $16 USD / MTok | $80 USD / MTok |
| Claude Mythos 5.2 | $16 USD / MTok | $80 USD / MTok |
| Claude Opus 5.6 | $8 USD / MTok | $40 USD / MTok |
| Claude Opus 5.5 | $8 USD / MTok | $40 USD / MTok |
| Claude Opus 5 | $10 USD / MTok | $50 USD / MTok |

[Availability of fast mode](https://platform.claude.com/docs/en/build-with-claude/fast-mode#feature-availability) lists the platforms for each model. For Claude Opus 5.6, these prices apply on Claude Models on Google Cloud (Anthropic managed). Fast mode is in research preview for Claude Opus 5.

[Prompt caching multipliers](https://platform.claude.com/docs/en/about-claude/pricing#prompt-caching) and the [data residency multiplier](https://platform.claude.com/docs/en/about-claude/pricing#data-residency-pricing) apply on top of fast mode prices. Fast mode is not available with the [Batch API](https://platform.claude.com/docs/en/about-claude/pricing#batch-processing).
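
The following sketch shows how these modifiers can combine for Claude Opus 5.5, assuming that they multiply together starting from the fast mode price. The `stacked_rate` helper is hypothetical.

```python
from decimal import Decimal

FAST_INPUT = Decimal("8")    # Claude Opus 5.5 fast mode input, USD per MTok
FAST_OUTPUT = Decimal("40")  # Claude Opus 5.5 fast mode output, USD per MTok
CACHE_HIT = Decimal("0.05")  # Claude Opus 5.5 cache hit multiplier
US_ONLY = Decimal("1.1")     # data residency multiplier


def stacked_rate(base, *multipliers):
    """Hypothetical helper: apply each multiplier to a per-MTok rate."""
    # Assumption: modifiers compose by multiplication.
    for multiplier in multipliers:
        base *= multiplier
    return base


print(f"${stacked_rate(FAST_INPUT, CACHE_HIT, US_ONLY):.2f}")  # $0.44
print(f"${stacked_rate(FAST_OUTPUT, US_ONLY):.2f}")            # $44.00
```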

On Claude Models on Google Cloud (Google managed), Google Cloud sets fast mode prices, including the price for Claude Opus 5.6. For those prices and for how other cloud platforms bill, see [Cloud platform pricing](https://platform.claude.com/docs/en/about-claude/pricing#cloud-platform-pricing).

### Batch processing

The Batch API allows asynchronous processing of large volumes of requests with a 50 percent discount on both input and output tokens.

| Model | Batch input | Batch output |
| :---- | :---- | :---- |
| Claude Fable 5.2 | $4 / MTok | $20 / MTok |
| Claude Mythos 5.2 ([limited availability](https://support.claude.com/articles/14604842)) | $4 / MTok | $20 / MTok |
| Claude Fable 5.1 | $5 / MTok | $25 / MTok |
| Claude Mythos 5.1 ([limited availability](https://support.claude.com/articles/14604842)) | $5 / MTok | $25 / MTok |
| Claude Fable 5 | $5 / MTok | $25 / MTok |
| Claude Mythos 5 ([limited availability](https://support.claude.com/articles/14604842)) | $5 / MTok | $25 / MTok |
| Claude Opus 5.6 | $2 / MTok | $10 / MTok |
| Claude Opus 5.5 | $2 / MTok | $10 / MTok |
| Claude Opus 5 | $2.50 / MTok | $12.50 / MTok |
| Claude Opus 4.8 | $2.50 / MTok | $12.50 / MTok |
| Claude Opus 4.7 | $2.50 / MTok | $12.50 / MTok |
| Claude Opus 4.6 | $2.50 / MTok | $12.50 / MTok |
| Claude Opus 4.5 | $2.50 / MTok | $12.50 / MTok |
| Claude Opus 4.1 ([retired, except on Claude Models on Google Cloud (Google managed) and Bedrock](https://platform.claude.com/docs/en/about-claude/model-deprecations)) | $7.50 / MTok | $37.50 / MTok |
| Claude Opus 4 ([retired, except on Claude Models on Google Cloud (Google managed)](https://platform.claude.com/docs/en/about-claude/model-deprecations)) | $7.50 / MTok | $37.50 / MTok |
| Claude Sonnet 5.6 | $1 / MTok | $5 / MTok |
| Claude Sonnet 5.5 | $1 / MTok | $5 / MTok |
| Claude Sonnet 5 | $1 / MTok | $5 / MTok |
| Claude Sonnet 4.6 | $1.50 / MTok | $7.50 / MTok |
| Claude Sonnet 4.5 ([retired, except on Amazon Bedrock (bedrock-runtime)](https://platform.claude.com/docs/en/about-claude/model-deprecations)) | $1.50 / MTok | $7.50 / MTok |
| Claude Sonnet 4 ([retired, except on Claude Models on Google Cloud (Google managed)](https://platform.claude.com/docs/en/about-claude/model-deprecations)) | $1.50 / MTok | $7.50 / MTok |
| Claude Haiku 5.5 (for prompts up to 100,000 tokens) | $0.05 / MTok | $0.25 / MTok |
| Claude Haiku 5.5 (for prompts over 100,000 tokens) | $0.25 / MTok | $1.25 / MTok |
| Claude Haiku 4.5 | $0.50 / MTok | $2.50 / MTok |

* **MTok:** Million tokens. $5 / MTok is $5 for every million tokens.
* **Limited availability:** Available only to organizations verified through Anthropic’s verification programs, such as the [Cyber Verification Program](https://support.claude.com/articles/14604842). To request access, apply to the program that covers your use case.
* **Retired:** May still be available on other cloud platforms. See [Model deprecations](https://platform.claude.com/docs/en/about-claude/model-deprecations) for more.
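
As a minimal sketch, the following code prices one job on Claude Sonnet 4.6 at standard and batch rates. The `job_cost` helper and the workload sizes are hypothetical, and the sketch assumes no prompt caching.

```python
from decimal import Decimal


def job_cost(requests, input_tokens, output_tokens, input_rate, output_rate):
    """Hypothetical helper: USD cost of identical requests at per-MTok rates."""
    # Assumption: no cache writes or reads.
    per_request = input_tokens * input_rate + output_tokens * output_rate
    return requests * per_request / 1_000_000


# Hypothetical job: 10,000 requests with 1,500 input and 300 output tokens each.
standard = job_cost(10_000, 1_500, 300, Decimal("3"), Decimal("15"))
batch = job_cost(10_000, 1_500, 300, Decimal("1.50"), Decimal("7.50"))
print(f"${standard:.2f} standard, ${batch:.2f} batch")  # $90.00 standard, $45.00 batch
```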

For more information about batch processing, see [Batch processing](https://platform.claude.com/docs/en/build-with-claude/batch-processing).

### Long context pricing

Claude 4.6 and later models (except Claude Haiku 5.5) and [Claude Mythos Preview](https://anthropic.com/glasswing) include the full [1M token context window](https://platform.claude.com/docs/en/build-with-claude/context-windows) at standard pricing. (A 900k-token request is billed at the same per-token rate as a 9k-token request.) Prompt caching and batch processing discounts apply at standard rates across the full context window.

Claude Haiku 5.5 is priced by prompt length: a request whose prompt is over 100,000 tokens pays higher prices. A request’s prompt length counts all of its input tokens, including cache reads and cache writes. Each request is priced on its own: a request over the threshold pays the higher prices even when part of its prompt is a cache hit, and earlier requests keep the prices they were billed at. The [model pricing](https://platform.claude.com/docs/en/about-claude/pricing#model-pricing) and [batch processing pricing](https://platform.claude.com/docs/en/about-claude/pricing#batch-processing) sections list both sets of prices.
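
The threshold rule can be sketched as follows, assuming that the selected prices apply to every token in the request, including output. The `haiku_cost` helper, its parameter names, and the token counts are hypothetical, and only 5-minute cache writes are modeled.

```python
from decimal import Decimal

THRESHOLD = 100_000
# USD per MTok: (input, 5m cache write, cache read, output)
UP_TO = (Decimal("0.10"), Decimal("0.125"), Decimal("0.01"), Decimal("0.50"))
OVER = (Decimal("0.50"), Decimal("0.625"), Decimal("0.05"), Decimal("2.50"))


def haiku_cost(uncached, cache_write, cache_read, output):
    """Hypothetical helper: USD cost of one Claude Haiku 5.5 request."""
    # Prompt length counts cache reads and writes as well as uncached input.
    prompt_length = uncached + cache_write + cache_read
    # Assumption: the chosen tier applies to the whole request.
    rates = OVER if prompt_length > THRESHOLD else UP_TO
    counts = (uncached, cache_write, cache_read, output)
    return sum(rate * count for rate, count in zip(rates, counts)) / 1_000_000


print(f"${haiku_cost(10_000, 0, 85_000, 1_000):.5f}")  # $0.00235 (95k prompt)
print(f"${haiku_cost(10_000, 0, 95_000, 1_000):.5f}")  # $0.01225 (105k prompt)
```

In the second call, most of the prompt is a cache hit, but the cached tokens still push the request over the threshold.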

### Tool use pricing

Tool use requests are priced based on:

1. The total number of input tokens sent to the model (including those in the `tools` parameter).
2. The number of output tokens generated.
3. For server-side tools, additional usage-based pricing (for example, web search charges per search performed).

Requests that use client-side tools are priced the same as any other Claude API request. Server-side tools can incur additional usage-based charges.

The additional tokens from tool use come from:

* The `tools` parameter in API requests (tool names, descriptions, and schemas)
* `tool_use` content blocks in API requests and responses
* `tool_result` content blocks in API requests

When you use `tools`, the API also automatically includes a special system prompt for the model that enables tool use. The following table lists the number of tool use tokens that each model requires (excluding the additional tokens listed earlier). The table assumes that you provide at least one tool. If you provide no `tools`, a tool choice of `none` uses 0 additional system prompt tokens.

| Model | Tool use system prompt tokens: auto, none | Tool use system prompt tokens: any, tool |
| :---- | :---- | :---- |
| Claude Opus 5.6 | 285 tokens |  |
| Claude Opus 5.5 | 286 tokens |  |
| Claude Opus 5 | 286 tokens | 406 tokens |
| Claude Opus 4.8 | 290 tokens | 410 tokens |
| Claude Opus 4.7 | 675 tokens | 804 tokens |
| Claude Opus 4.6 | 497 tokens | 589 tokens |
| Claude Opus 4.5 | 496 tokens | 588 tokens |
| Claude Opus 4.1 ([retired, except on Claude Models on Google Cloud (Google managed) and Bedrock](https://platform.claude.com/docs/en/about-claude/model-deprecations)) | 313 tokens | 315 tokens |
| Claude Opus 4 ([retired, except on Claude Models on Google Cloud (Google managed)](https://platform.claude.com/docs/en/about-claude/model-deprecations)) | 313 tokens | 315 tokens |
| Claude Sonnet 5.6 | 285 tokens |  |
| Claude Sonnet 5.5 | 286 tokens |  |
| Claude Sonnet 5 | 354 tokens | 474 tokens |
| Claude Sonnet 4.6 | 497 tokens | 589 tokens |
| Claude Sonnet 4.5 ([retired, except on Amazon Bedrock (bedrock-runtime)](https://platform.claude.com/docs/en/about-claude/model-deprecations)) | 496 tokens | 588 tokens |
| Claude Sonnet 4 ([retired, except on Claude Models on Google Cloud (Google managed)](https://platform.claude.com/docs/en/about-claude/model-deprecations)) | 313 tokens | 315 tokens |
| Claude Haiku 5.5 | 286 tokens | 406 tokens |
| Claude Haiku 4.5 | 496 tokens | 588 tokens |

* **auto, none:** The count when `tool_choice` is `auto` or `none`.
* **any, tool:** The count when `tool_choice` is `any` or `tool`.
* **Retired:** May still be available on other cloud platforms. See [Model deprecations](https://platform.claude.com/docs/en/about-claude/model-deprecations) for more.

These token counts are added to your normal input and output tokens to calculate the total cost of a request.
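
The following minimal sketch totals a tool use request on Claude Opus 4.8, assuming that the tool use system prompt is billed at the input rate. The `tool_request_cost` helper and the definition, message, and output token counts are hypothetical.

```python
from decimal import Decimal

# Claude Opus 4.8 tool use system prompt tokens, by tool_choice.
SYSTEM_PROMPT_TOKENS = {"auto": 290, "none": 290, "any": 410, "tool": 410}
INPUT_RATE, OUTPUT_RATE = Decimal("5"), Decimal("25")  # USD per MTok


def tool_request_cost(tool_choice, definition_tokens, message_tokens, output_tokens):
    """Hypothetical helper: USD cost of one request with at least one tool."""
    # Assumption: the system prompt tokens are billed as uncached input.
    input_tokens = SYSTEM_PROMPT_TOKENS[tool_choice] + definition_tokens + message_tokens
    return (input_tokens * INPUT_RATE + output_tokens * OUTPUT_RATE) / 1_000_000


print(f"${tool_request_cost('auto', 200, 1_000, 300):.5f}")  # $0.01495
print(f"${tool_request_cost('any', 200, 1_000, 300):.5f}")   # $0.01555
```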

To estimate a request’s input tokens, including its tools, see [Token counting](https://platform.claude.com/docs/en/build-with-claude/token-counting). Counting also works for models that the table doesn’t list.

For each model’s token prices, see [Model pricing](https://platform.claude.com/docs/en/about-claude/pricing#model-pricing). For implementation and best practices, see [Tool use with Claude](https://platform.claude.com/docs/en/agents-and-tools/tool-use/overview).

### Specific tool pricing

#### Bash tool

The bash tool definition adds the following input tokens to your request. This is in addition to the per-model [tool use system prompt](https://platform.claude.com/docs/en/agents-and-tools/tool-use/overview#pricing) that applies whenever any tool is present.

| Model | Additional input tokens |
| ----- | ----- |
| Claude 4.7 and later models and Claude Mythos Preview | 325 tokens |
| Claude 4.6 and earlier models | 244 tokens |

Additional tokens are consumed by:

* Command outputs (stdout/stderr)
* Error messages
* Large file contents

See [tool use pricing](https://platform.claude.com/docs/en/about-claude/pricing#tool-use-pricing) for complete pricing details.

#### Code execution tool

**Code execution is free when used with web search or web fetch.** When `web_search_20260209` (or later) or `web_fetch_20260209` (or later) is included in your API request, there are no additional charges for code execution tool calls beyond the standard input and output token costs.

When used without these tools, code execution is billed by execution time, tracked separately from token usage:

* Execution time is billed with a minimum of 5 minutes.
* Each organization receives **1,550 free hours** of usage per month.
* Usage beyond 1,550 hours is billed at **$0.05 USD per hour, per container**.
* If files are included in the request, execution time is billed even if the tool is not called, because files are preloaded onto the container.
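
These rules can be sketched as a monthly estimate, with the free hours deducted from the organization’s total. The `monthly_execution_cost` helper and the hour count are hypothetical.

```python
from decimal import Decimal

FREE_HOURS = Decimal(1_550)
USD_PER_HOUR = Decimal("0.05")


def monthly_execution_cost(container_hours):
    """Hypothetical helper: USD charge for a month of container hours."""
    hours = Decimal(container_hours)
    return max(hours - FREE_HOURS, Decimal(0)) * USD_PER_HOUR


# 2,000 container hours, 450 of them beyond the free hours.
print(f"${monthly_execution_cost(2_000):.2f}")  # $22.50
```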

Code execution usage is tracked in the response:

```json
{
  "usage": {
    "input_tokens": 105,
    "output_tokens": 239,
    "server_tool_use": {
      "code_execution_requests": 1
    }
  }
}
```

#### Text editor tool

The text editor tool is priced like other tools: you pay the standard input and output token prices for the Claude model you’re using.

The text editor tool adds the following input tokens to your request:

| Tool | Additional input tokens |
| ----- | ----- |
| `text_editor_20250728` (Claude 4.7 and later models and Claude Mythos Preview) | 974 tokens |
| `text_editor_20250728` (Claude 4.6 and earlier models) | 745 tokens |
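
When you enable several tools, their fixed token costs can add up. The following sketch estimates the overhead for the bash and text editor tools on Claude Opus 4.8 with `tool_choice` set to `auto`, assuming that the counts are additive and uncached. The `fixed_overhead` helper and the dictionary keys are hypothetical.

```python
from decimal import Decimal

TOOL_USE_SYSTEM_PROMPT = 290  # Claude Opus 4.8, tool_choice auto or none
TOOL_TOKENS = {"bash": 325, "text_editor": 974}  # Claude 4.7 and later; hypothetical keys
INPUT_RATE = Decimal("5")  # USD per MTok


def fixed_overhead(tools):
    """Hypothetical helper: input tokens added before any messages are counted."""
    # Assumption: the per-tool counts add to the shared system prompt count.
    return TOOL_USE_SYSTEM_PROMPT + sum(TOOL_TOKENS[tool] for tool in tools)


tokens = fixed_overhead(["bash", "text_editor"])
print(tokens, f"${tokens * INPUT_RATE / 1_000_000:.6f}")  # 1589 $0.007945
```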

See [tool use pricing](https://platform.claude.com/docs/en/about-claude/pricing#tool-use-pricing) for complete pricing details.

#### Web search tool

Web search usage is charged in addition to token usage:

```json
{
  "usage": {
    "input_tokens": 105,
    "output_tokens": 6039,
    "cache_read_input_tokens": 7123,
    "cache_creation_input_tokens": 7345,
    "server_tool_use": {
      "web_search_requests": 1
    }
  }
}
```

On the Claude API, web search costs **$10 USD per 1,000 searches**, plus standard token costs for search-generated content. Search results count as input tokens, both while Claude keeps searching within a turn and in later conversation turns.

Each web search counts as one use, regardless of the number of results returned. A web search that fails with an error is not billed.
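
As a minimal sketch, the following code prices the sample `usage` object in this section. It assumes Claude Sonnet 4.6 rates and that all cache writes go to the 5-minute cache. The `usage_cost` helper is hypothetical.

```python
from decimal import Decimal

# Assumption: Claude Sonnet 4.6 rates in USD per MTok, with 5-minute cache writes.
RATES = {
    "input_tokens": Decimal("3"),
    "output_tokens": Decimal("15"),
    "cache_read_input_tokens": Decimal("0.30"),
    "cache_creation_input_tokens": Decimal("3.75"),
}
USD_PER_SEARCH = Decimal(10) / 1_000


def usage_cost(usage):
    """Hypothetical helper: token cost plus the per-search charge, in USD."""
    tokens = sum(rate * usage.get(field, 0) for field, rate in RATES.items()) / 1_000_000
    searches = usage.get("server_tool_use", {}).get("web_search_requests", 0)
    return tokens + searches * USD_PER_SEARCH


usage = {
    "input_tokens": 105,
    "output_tokens": 6039,
    "cache_read_input_tokens": 7123,
    "cache_creation_input_tokens": 7345,
    "server_tool_use": {"web_search_requests": 1},
}
print(f"${usage_cost(usage):.4f}")  # $0.1306
```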

#### Web fetch tool

Web fetch usage has **no additional charges** beyond standard token costs:

```json
{
  "usage": {
    "input_tokens": 25039,
    "output_tokens": 931,
    "cache_read_input_tokens": 0,
    "cache_creation_input_tokens": 0,
    "server_tool_use": {
      "web_fetch_requests": 1
    }
  }
}
```

On the Claude API, you pay only standard token costs for fetched content that becomes part of your conversation context.

To avoid spending excessive tokens on unexpectedly large content, set the `max_content_tokens` parameter to a limit that fits your use case and budget.

Example token usage for typical content:

* Average webpage (10 kB): about 2,500 tokens
* Large documentation page (100 kB): about 25,000 tokens
* Research paper PDF (500 kB): about 125,000 tokens
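
These examples work out to roughly 250 tokens per kB. The following rough sketch uses that ratio to estimate the input cost of a fetch at Claude Sonnet 4.6 rates, assuming that `max_content_tokens` caps the tokens added to the context. The `fetch_cost` helper and the 50,000-token limit are hypothetical.

```python
from decimal import Decimal

TOKENS_PER_KB = 250        # assumption: ratio implied by the examples above
INPUT_RATE = Decimal("3")  # Claude Sonnet 4.6, USD per MTok


def fetch_cost(size_kb, max_content_tokens=None):
    """Hypothetical helper: estimated USD input cost of one fetched document."""
    tokens = size_kb * TOKENS_PER_KB
    if max_content_tokens is not None:
        # Assumption: content beyond the limit does not enter the context.
        tokens = min(tokens, max_content_tokens)
    return tokens * INPUT_RATE / 1_000_000


print(f"${fetch_cost(500):.3f}")          # $0.375
print(f"${fetch_cost(500, 50_000):.3f}")  # $0.150
```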

#### Computer use tool

Computer use follows the standard [tool use pricing in the tool use overview](https://platform.claude.com/docs/en/agents-and-tools/tool-use/overview#pricing). When using the computer use tool:

**Toolset definition overhead:** Declaring `computer_toolset_20260801` with its default members adds about 4,500 input tokens to a request: about 4,590 on Claude Sonnet 5 and about 4,520 on the other supported models. These tokens cover the member tool definitions and the tool use system prompt. Disabling `zoom` with `configs` removes about 410 of those tokens. The response `usage` reports the exact count for a request, and you can estimate it in advance with the [token counting endpoint](https://platform.claude.com/docs/en/build-with-claude/token-counting).

**Earlier tool versions:** The following figures apply to the `computer_20251124` and `computer_20250124` tool versions, not to `computer_toolset_20260801`:

* System prompt overhead: 466–499 tokens added to the system prompt
* Tool definition: about 735 input tokens for each tool definition (measured with `computer_20250124`)

**Additional token consumption:**

* Screenshot and zoom images returned in tool results, billed as image input (see [Resolution and token cost](https://platform.claude.com/docs/en/build-with-claude/vision#evaluate-image-size))
* Tool execution results returned to Claude
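
The toolset overhead applies to each request that declares the toolset, so it grows with the number of requests in a task. The following rough sketch estimates that overhead on Claude Sonnet 5, assuming no prompt caching and excluding screenshots and tool results. The `toolset_overhead_cost` helper and the 20-request task are hypothetical.

```python
from decimal import Decimal

TOOLSET_TOKENS = 4_590     # approximate, Claude Sonnet 5 with default members
ZOOM_TOKENS = 410          # approximate saving when zoom is disabled
INPUT_RATE = Decimal("2")  # Claude Sonnet 5, USD per MTok


def toolset_overhead_cost(requests, zoom_enabled=True):
    """Hypothetical helper: USD spent on the toolset definition alone."""
    # Assumption: the definition is billed as uncached input on every request.
    tokens = TOOLSET_TOKENS if zoom_enabled else TOOLSET_TOKENS - ZOOM_TOKENS
    return requests * tokens * INPUT_RATE / 1_000_000


print(f"${toolset_overhead_cost(20):.4f}")                      # $0.1836
print(f"${toolset_overhead_cost(20, zoom_enabled=False):.4f}")  # $0.1672
```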

<Note>
  If you also use the bash or text editor tools alongside computer use, those tools have their own token costs as documented on their respective pages.
</Note>

#### Browser use tool

Browser use follows the standard [tool use pricing in the tool use overview](https://platform.claude.com/docs/en/agents-and-tools/tool-use/overview#pricing). When using the browser use tool:

**Toolset definition overhead:** Declaring `browser_toolset_20260801` with its default members adds about 6,600 input tokens to a request: about 6,670 on Claude Sonnet 5 and about 6,610 on the other supported models. These tokens cover the member tool definitions and the tool use system prompt. Enabling all four optional members adds about 880 tokens, and disabling members with `configs` reduces the count. The response `usage` reports the exact count for a request, and you can estimate it in advance with the [token counting endpoint](https://platform.claude.com/docs/en/build-with-claude/token-counting).

**Additional token consumption:**

* Screenshot and zoom images returned in tool results, billed as image input (see [Resolution and token cost](https://platform.claude.com/docs/en/build-with-claude/vision#evaluate-image-size))
* Text tool results returned to Claude, such as accessibility trees, page text, and console or network entries

<Note>
  If you also use the computer use tool, bash tool, text editor tool, or your own tools alongside browser use, those tools have their own token costs as documented on their respective pages.
</Note>

## Claude Managed Agents pricing

[Claude Managed Agents](https://platform.claude.com/docs/en/managed-agents/overview) is billed on two dimensions: tokens and session runtime.

On Claude Platform on AWS, session token and runtime charges convert to Claude Consumption Units at the standard rate (see [Claude Platform on AWS pricing](https://platform.claude.com/docs/en/about-claude/pricing#claude-platform-on-aws-pricing)). [Claude Models on Google Cloud (Anthropic managed)](https://platform.claude.com/docs/en/build-with-claude/claude-models-on-google-cloud/anthropic-managed#billing) also bills usage in Claude Consumption Units.

For pricing of [self-hosted Claude Managed Agents](https://platform.claude.com/docs/en/managed-agents/self-hosted), contact your Anthropic account team.

On Amazon Bedrock, AWS bills Claude Managed Agents usage, and the rates in this section don’t apply. See [Cloud platform pricing](https://platform.claude.com/docs/en/about-claude/pricing#cloud-platform-pricing).

### Tokens

All tokens consumed by a Claude Managed Agents session are billed at the rates shown in [Model pricing](https://platform.claude.com/docs/en/about-claude/pricing#model-pricing). These pricing rules also apply:

* [Prompt caching multipliers](https://platform.claude.com/docs/en/about-claude/pricing#prompt-caching) apply identically.
* Web search triggered inside a session incurs the standard charge of $10 USD per 1,000 searches.
* [Fast mode premium pricing](https://platform.claude.com/docs/en/about-claude/pricing#fast-mode-pricing) applies when an agent’s `model.speed` is set to `"fast"`.

The [data residency multiplier](https://platform.claude.com/docs/en/about-claude/pricing#data-residency-pricing) also applies: when an agent’s `model.inference_geo` is pinned to `"us"`, tokens consumed by sessions running that agent are billed at 1.1x the standard rates, the same multiplier that applies to US-only inference on the Messages API.
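
The following minimal sketch combines the data residency multiplier with web search charges. It uses Claude Opus 5.6 rates, assumes the 1.1x multiplier applies to token charges only (not to searches), and ignores prompt caching, fast mode, and session runtime. The function name and usage numbers are hypothetical.

```python
from decimal import Decimal

INPUT_RATE = Decimal("4")  # Claude Opus 5.6, USD per MTok
OUTPUT_RATE = Decimal("20")  # Claude Opus 5.6, USD per MTok
US_ONLY_MULTIPLIER = Decimal("1.1")
SEARCH_RATE = Decimal("10")  # USD per 1,000 searches


def token_and_search_cost(
    input_tokens: int, output_tokens: int, searches: int, us_only: bool
) -> Decimal:
    """Hypothetical helper: estimate token and web search charges in USD."""
    token_cost = (input_tokens * INPUT_RATE + output_tokens * OUTPUT_RATE) / 1_000_000
    if us_only:
        # Assumption: the multiplier covers tokens only, not web search charges.
        token_cost *= US_ONLY_MULTIPLIER
    return token_cost + searches * SEARCH_RATE / 1_000


# Hypothetical session: 50,000 input tokens, 15,000 output tokens, 20 searches.
standard = token_and_search_cost(50_000, 15_000, 20, us_only=False)
us_pinned = token_and_search_cost(50_000, 15_000, 20, us_only=True)

print(f"${standard:.2f} ${us_pinned:.2f}")  # $0.70 $0.75
```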

The following Messages API modifiers do **not** apply to Claude Managed Agents sessions:

| Modifier | Why it doesn’t apply |
| ----- | ----- |
| [Batch API discount](https://platform.claude.com/docs/en/about-claude/pricing#batch-processing) | Sessions are stateful and interactive. There is no batch mode. |
| [Cloud platform pricing](https://platform.claude.com/docs/en/about-claude/pricing#cloud-platform-pricing) | Claude Managed Agents isn’t available on partner-operated cloud platforms, except Amazon Bedrock. There, AWS bills sessions, and the Claude Managed Agents rates on this page don’t apply. |

### Session runtime

| SKU | Rate | Metering |
| ----- | ----- | ----- |
| Session runtime | $0.08 USD per session-hour | `running` status duration |

Runtime is measured to the millisecond and accrues only while the session’s status is `running`. Time spent `idle` (waiting for your next message or a tool confirmation), `rescheduling`, or `terminated` does not count toward runtime. A session with async tools stays `running` while other work continues, even when a tool call waits for your answer. See the [cost and budgets of async tools](https://platform.claude.com/docs/en/managed-agents/async-tools-run#cost-and-budgets).
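
This metering rule can be sketched as a sum over the time spent in each status. The list of `(status, milliseconds)` pairs is a hypothetical representation for illustration, not an API response format, and the function name is also hypothetical.

```python
from decimal import Decimal

RATE_PER_SESSION_HOUR = Decimal("0.08")  # USD
MS_PER_HOUR = 3_600_000


def runtime_cost(intervals: list[tuple[str, int]]) -> Decimal:
    """Hypothetical helper: bill only the milliseconds spent in `running`."""
    running_ms = sum(ms for status, ms in intervals if status == "running")
    return running_ms * RATE_PER_SESSION_HOUR / MS_PER_HOUR


# Assumption: a made-up session timeline of (status, duration in milliseconds).
timeline = [
    ("running", 1_500_000),  # 25 minutes, billed
    ("idle", 2_400_000),  # 40 minutes, not billed
    ("rescheduling", 30_000),  # 30 seconds, not billed
    ("running", 1_200_000),  # 20 minutes, billed
]

print(f"${runtime_cost(timeline):.4f}")  # $0.0600
```

In this timeline, only 45 minutes (0.75 hours) count toward runtime, even though the session spans more than 85 minutes.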

<Note>
  For Claude Managed Agents, session runtime replaces the [code execution](https://platform.claude.com/docs/en/about-claude/pricing#code-execution-tool) container-hour billing model. You are not billed separately for container hours on top of session runtime.
</Note>

### Worked example

In this example, a 1-hour coding session using Claude Opus 5.6 consumes 50,000 input tokens and 15,000 output tokens:

| Line item | Calculation | Cost |
| ----- | ----- | ----- |
| Input tokens | 50,000 × $4 USD / 1,000,000 | $0.20 USD |
| Output tokens | 15,000 × $20 USD / 1,000,000 | $0.30 USD |
| Session runtime | 1.0 hour × $0.08 USD | $0.08 USD |
| **Total** |  | **$0.58 USD** |

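If prompt caching is active and 40,000 of the input tokens are cache reads, those tokens are billed at 0.05x the base input rate ($0.20 / MTok). This breakdown bills the remaining 10,000 tokens at the base input rate and doesn’t include cache write charges: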

| Line item | Calculation | Cost |
| ----- | ----- | ----- |
| Uncached input tokens | 10,000 × $4 USD / 1,000,000 | $0.04 USD |
| Cache read tokens | 40,000 × $4 USD × 0.05 / 1,000,000 | $0.008 USD |
| Output tokens | 15,000 × $20 USD / 1,000,000 | $0.30 USD |
| Session runtime | 1.0 hour × $0.08 USD | $0.08 USD |
| **Total** |  | **$0.428 USD** |
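
Both tables follow the same formula, which the following minimal sketch reproduces so you can try other usage numbers. It assumes Claude Opus 5.6 rates and no cache writes, web searches, fast mode, or data residency multiplier. The function and parameter names are hypothetical.

```python
from decimal import Decimal

# Claude Opus 5.6 rates in USD per million tokens (MTok).
INPUT_RATE = Decimal("4")
OUTPUT_RATE = Decimal("20")
CACHE_READ_MULTIPLIER = Decimal("0.05")
RUNTIME_RATE = Decimal("0.08")  # USD per session-hour


def session_cost(
    input_tokens: int,
    output_tokens: int,
    running_hours: Decimal,
    cache_read_tokens: int = 0,
) -> Decimal:
    """Hypothetical helper: `cache_read_tokens` is a subset of `input_tokens`."""
    # Assumption: tokens that aren't cache reads are billed at the base input rate.
    uncached_tokens = input_tokens - cache_read_tokens
    token_cost = (
        uncached_tokens * INPUT_RATE
        + cache_read_tokens * INPUT_RATE * CACHE_READ_MULTIPLIER
        + output_tokens * OUTPUT_RATE
    ) / 1_000_000
    return token_cost + running_hours * RUNTIME_RATE


without_cache = session_cost(50_000, 15_000, Decimal("1"))
with_cache = session_cost(50_000, 15_000, Decimal("1"), cache_read_tokens=40_000)

print(f"${without_cache:.3f} ${with_cache:.3f}")  # $0.580 $0.428
```

The sketch uses `Decimal` rather than `float` to avoid binary floating-point rounding in fractions of a cent.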

## Additional pricing considerations

### Cost optimization strategies

When building agents with Claude:

1. **Use appropriate models:** Start with Claude Opus 5.6 for most workloads. Then, try a lower [effort](https://platform.claude.com/docs/en/build-with-claude/effort) level or a lower-cost model (Claude Sonnet 5.6 or Claude Haiku 5.5). Compare the cost per completed task, as [Optimizing for cost and intelligence](https://platform.claude.com/docs/en/about-claude/models/optimizing-for-cost-and-intelligence) describes.
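2. **Implement prompt caching:** Cache repeated context so that later requests pay the cache hit rate instead of the base input rate.
3. **Batch operations:** Use the Batch API for tasks that aren’t time-sensitive. The Batch API discount doesn’t apply to Claude Managed Agents sessions.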
4. **Monitor usage patterns:** Track token consumption to identify optimization opportunities.
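
One way to read “cost per completed task” is total spend divided by the number of tasks that succeeded. The following sketch assumes that definition. The configuration names, spend, and completion counts are made up for illustration and don’t reflect any real model.

```python
from decimal import Decimal


def cost_per_completed_task(total_spend: Decimal, completed_tasks: int) -> Decimal:
    """Hypothetical helper: spread all spend, including failed attempts, over successes."""
    if completed_tasks <= 0:
        raise ValueError("completed_tasks must be positive")
    return total_spend / completed_tasks


# Assumption: made-up results from running the same 100 tasks on two configurations.
results = {
    "config_a": cost_per_completed_task(Decimal("12"), 96),
    "config_b": cost_per_completed_task(Decimal("9"), 60),
}
cheapest = min(results, key=results.get)

print(f"{results['config_a']:.3f} {results['config_b']:.3f}")  # 0.125 0.150
print(cheapest)  # config_a
```

With these numbers, the configuration with the lower total spend costs more per completed task because it finishes fewer tasks.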

<Tip>
  For high-volume agent applications, contact the [enterprise sales team](https://claude.com/contact-sales) for custom pricing arrangements.
</Tip>

### Rate limits

Rate limits vary by usage tier and affect how many requests you can make:

* **Start tier:** Entry-level limits for getting started
* **Build tier:** Increased limits for growing applications
* **Scale tier:** Highest standard limits for production workloads

For detailed rate limit information, see [Rate limits](https://platform.claude.com/docs/en/api/rate-limits).

For limits beyond the Scale tier or for custom pricing arrangements, [contact the sales team](https://claude.com/contact-sales).

### Volume discounts

Volume discounts might be available for high-volume users and are negotiated case by case.

* Standard usage tiers use the pricing shown in [Model pricing](https://platform.claude.com/docs/en/about-claude/pricing#model-pricing).
* Enterprise customers can [email sales](mailto:sales@anthropic.com) for custom pricing.
* Academic and research discounts might be available.

### Enterprise pricing

Enterprise customers with specific needs can discuss the following options:

* Custom rate limits
* Volume discounts
* Dedicated support
* Custom terms

To discuss enterprise pricing options, email [sales@anthropic.com](mailto:sales@anthropic.com) or [contact sales from the Claude Console](https://platform.claude.com/spending/rate-limits).

## Billing and payment

* Billing is based on actual monthly usage.
* All payments are in USD.
* Credit card and invoicing options are available.
* Usage tracking is available in the [Claude Console](https://platform.claude.com/).

## Frequently asked questions

### How is token usage calculated?

Tokens are pieces of text that models process. The number of tokens a given text produces depends on the model’s tokenizer, the language, and the type of content. Claude 4.7 and later models and Claude Mythos Preview (`claude-mythos-preview`) use a newer tokenizer that produces approximately 30 percent more tokens for the same text than the tokenizer in earlier models. To see how many tokens a request uses on a specific model, send it to [Token counting](https://platform.claude.com/docs/en/build-with-claude/token-counting) with that model’s ID.
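
As a rough illustration, the following sketch shows how the tokenizer difference can change cost even when the rate stays the same: Claude Opus 4.6 and Claude Opus 4.7 both list $5 / MTok for base input tokens. It assumes a flat 30 percent increase, although the actual difference varies with the content. The function name and token count are hypothetical.

```python
from decimal import Decimal

INPUT_RATE = Decimal("5")  # USD per MTok for both Claude Opus 4.6 and Claude Opus 4.7


def estimate_newer_tokenizer_count(earlier_count: int) -> int:
    """Hypothetical helper: add 30 percent and round up to a whole token."""
    # Assumption: a flat 30 percent increase. Count tokens for a real figure.
    return (earlier_count * 130 + 99) // 100


earlier_tokens = 100_000  # Assumption: made-up count from an earlier model.
newer_tokens = estimate_newer_tokenizer_count(earlier_tokens)

earlier_cost = earlier_tokens * INPUT_RATE / 1_000_000
newer_cost = newer_tokens * INPUT_RATE / 1_000_000

print(newer_tokens)  # 130000
print(f"${earlier_cost:.2f} ${newer_cost:.2f}")  # $0.50 $0.65
```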

### Are there free tiers or trials?

The Claude API has no free tier or self-serve trial, and new accounts don’t include free credits. To get started, do one of the following:

* Buy credits on the [Billing](https://platform.claude.com/spending/billing) page (`platform.claude.com/spending/billing`) in the Claude Console. The minimum purchase is $5 USD.
* If you have a Claude Max, Ultra, or Team plan, claim the monthly API credits it includes. See [API credits for Max, Ultra, and Team plans](https://platform.claude.com/docs/en/about-claude/api-credits-for-subscribers).
* If you’re evaluating the Claude API for enterprise use, [contact sales](https://claude.com/contact-sales) about a trial.

### How do discounts stack?

You can combine the Batch API and prompt caching discounts, so a cache hit in a batch request receives both. See [prompt caching pricing](https://platform.claude.com/docs/en/about-claude/pricing#prompt-caching) for how the multipliers interact.
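
The following minimal sketch shows one way to estimate a stacked rate. It assumes the modifiers multiply and that the Batch API discount is 50 percent, so confirm both against the [Batch API discount](https://platform.claude.com/docs/en/about-claude/pricing#batch-processing) and prompt caching pricing sections. The base rate and cache read multiplier are those of Claude Opus 5.6, and the function name is hypothetical.

```python
from decimal import Decimal
from math import prod

BASE_INPUT_RATE = Decimal("4")  # Claude Opus 5.6, USD per MTok
CACHE_READ_MULTIPLIER = Decimal("0.05")  # Claude Opus 5.6 cache hit multiplier
BATCH_MULTIPLIER = Decimal("0.5")  # Assumption: 50 percent Batch API discount.


def effective_rate(base_rate: Decimal, *multipliers: Decimal) -> Decimal:
    """Hypothetical helper: apply each modifier to the base rate."""
    # Assumption: modifiers stack multiplicatively.
    return base_rate * prod(multipliers)


cache_only = effective_rate(BASE_INPUT_RATE, CACHE_READ_MULTIPLIER)
batch_only = effective_rate(BASE_INPUT_RATE, BATCH_MULTIPLIER)
stacked = effective_rate(BASE_INPUT_RATE, CACHE_READ_MULTIPLIER, BATCH_MULTIPLIER)

print(f"{cache_only:.2f} {batch_only:.2f} {stacked:.2f}")  # 0.20 2.00 0.10
```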

### What payment methods are accepted?

Major credit cards are accepted for standard accounts. To buy credits or manage your payment methods, go to the [Billing](https://platform.claude.com/spending/billing) page (`platform.claude.com/spending/billing`) in the Claude Console. Enterprise customers can arrange invoicing and other payment methods.

For additional questions about pricing, contact [support@anthropic.com](mailto:support@anthropic.com).
